---
title: Server-side fallback pricing
url: https://platform.claude.com/docs/en/build-with-claude/refusals-and-fallback/server-side-fallback/pricing
description: How each attempt of a request is billed, and where the response reports it.
featureMetadata:
  status: beta
  betaHeader: server-side-fallback-2026-07-01
  supportedModels:
    - claude-fable-5-2
    - claude-mythos-5-2
    - claude-fable-5-1
    - claude-mythos-5-1
    - claude-fable-5
    - claude-opus-5-6
    - claude-opus-5-5
    - claude-opus-5
    - claude-sonnet-5-6
    - claude-sonnet-5-5
  supportedPlatforms:
    Claude API: beta
    Claude Models on Google Cloud (Anthropic managed): beta
---

## Rates

Server-side fallback has no extra charge. Each attempt is billed at the [model prices](https://platform.claude.com/docs/en/about-claude/pricing#model-pricing) of the model that ran it.

| Attempt | Billed |
| ----- | ----- |
| Answered the request | Yes |
| Declined partway through its output | Yes, including output that a non-streaming response leaves out |
| Declined before any output | Only in the [billed categories](https://platform.claude.com/docs/en/build-with-claude/refusals-and-fallback/pricing#rates) |
| Skipped by [sticky routing](https://platform.claude.com/docs/en/build-with-claude/refusals-and-fallback/server-side-fallback/responses#sticky-routing) or couldn’t start | No |
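
The table reduces to a small decision rule. This is a minimal sketch of that rule, not part of any SDK: `Outcome`, `is_billed`, and the category names are hypothetical, and you would fill `billed_categories` from the billed categories page linked in the table.

```python
from enum import Enum, auto


class Outcome(Enum):
    """Hypothetical labels, one per row of the table."""

    ANSWERED = auto()
    DECLINED_MID_OUTPUT = auto()
    DECLINED_BEFORE_OUTPUT = auto()
    NOT_RUN = auto()  # skipped by sticky routing, or couldn't start


def is_billed(outcome, category=None, billed_categories=frozenset()):
    """Hypothetical helper: return True if the table says the attempt is billed."""
    if outcome in (Outcome.ANSWERED, Outcome.DECLINED_MID_OUTPUT):
        return True
    if outcome is Outcome.DECLINED_BEFORE_OUTPUT:
        # The only row where the category changes the answer.
        return category in billed_categories
    return False


# Placeholder names, not real categories.
billed = frozenset({"CATEGORY_A"})
print(is_billed(Outcome.DECLINED_BEFORE_OUTPUT, "CATEGORY_A", billed))  # True
print(is_billed(Outcome.DECLINED_BEFORE_OUTPUT, "CATEGORY_B", billed))  # False
```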

## How usage is counted

`usage.iterations` records the token counts of each attempt. The top-level `usage` counts describe only the attempt that produced the returned message, and they never combine tokens from different models. In the following response, `FALLBACK_MODEL_ID` stands for the model that answered.

```json Response
{
  "usage": {
    "input_tokens": 412,
    "output_tokens": 264,
    "iterations": [
      {
        "type": "message",
        "model": "claude-fable-5",
        "input_tokens": 535,
        "output_tokens": 0,
        "cache_read_input_tokens": 0,
        "cache_creation_input_tokens": 0
      },
      {
        "type": "fallback_message",
        "model": "FALLBACK_MODEL_ID",
        "input_tokens": 412,
        "output_tokens": 264,
        "cache_read_input_tokens": 0,
        "cache_creation_input_tokens": 0
      }
    ]
  }
}
```
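
Because each model has its own prices, it helps to total tokens per model from `usage.iterations` instead of reading the top-level counts. This minimal sketch uses the numbers from the response above and assumes the response is already parsed into a dictionary. The `tokens_by_model` helper is hypothetical.

```python
TOKEN_FIELDS = (
    "input_tokens",
    "output_tokens",
    "cache_read_input_tokens",
    "cache_creation_input_tokens",
)


def tokens_by_model(usage):
    """Hypothetical helper: sum each token field per model across attempts."""
    totals = {}
    for attempt in usage.get("iterations", []):
        counts = totals.setdefault(attempt["model"], dict.fromkeys(TOKEN_FIELDS, 0))
        for field in TOKEN_FIELDS:
            counts[field] += attempt.get(field, 0)  # treat a missing field as zero
    return totals


# The example response, with the zero-valued cache fields left out.
usage = {
    "input_tokens": 412,
    "output_tokens": 264,
    "iterations": [
        {"type": "message", "model": "claude-fable-5",
         "input_tokens": 535, "output_tokens": 0},
        {"type": "fallback_message", "model": "FALLBACK_MODEL_ID",
         "input_tokens": 412, "output_tokens": 264},
    ],
}

for model, counts in tokens_by_model(usage).items():
    print(model, counts["input_tokens"], counts["output_tokens"])
# claude-fable-5 535 0
# FALLBACK_MODEL_ID 412 264
```

The first attempt's 535 input tokens appear only in `usage.iterations`, so accounting based on the top-level counts alone would miss them.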

* A declined attempt reports its tokens whether or not it’s billed. To tell whether a decline before any output is billed, read its category from `trigger.category` on the `fallback` block that follows it.
* In a stream, text that the first model wrote is counted twice: once in that model’s output tokens and again in the fallback model’s input tokens.
* The API applies [fallback credit](https://platform.claude.com/docs/en/build-with-claude/fallback-credit) for you. The credit appears on the fallback attempt’s entry as cache reads in place of cache writes, and it can be zero. A turn served by sticky routing gets no credit.
* An attempt that runs in fast mode follows [Fast mode pricing](https://platform.claude.com/docs/en/about-claude/pricing#fast-mode-pricing).
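
These rules can be combined into a rough cost estimate. The sketch below covers a turn that a fallback model answered without server tools: `usage.iterations` holds an entry for each model that declined and then the entry that answered, and `content` holds one `fallback` block for each model that declined. It treats an attempt with zero output tokens as one that declined before any output. The `claude-fable-5` prices are its model prices, with the 5-minute cache write rate. The `FALLBACK_MODEL_ID` prices, category names, and `estimate_cost` helper are made up for illustration, and fast mode is ignored.

```python
# Prices in dollars per million tokens. The FALLBACK_MODEL_ID prices are placeholders.
PRICES = {
    "claude-fable-5": {"input_tokens": 10.0, "output_tokens": 50.0,
                       "cache_read_input_tokens": 1.0,
                       "cache_creation_input_tokens": 12.5},
    "FALLBACK_MODEL_ID": {"input_tokens": 1.0, "output_tokens": 5.0,
                          "cache_read_input_tokens": 0.1,
                          "cache_creation_input_tokens": 1.25},
}


def estimate_cost(response, prices, billed_categories):
    """Hypothetical helper: estimate dollars across all billed attempts."""
    *declined, answered = response["usage"]["iterations"]
    # One `fallback` block for each model that declined.
    categories = [block["trigger"]["category"]
                  for block in response["content"] if block["type"] == "fallback"]

    billed = [answered]
    for attempt, category in zip(declined, categories):
        # Billed if it declined partway through its output, or in a billed category.
        if attempt["output_tokens"] > 0 or category in billed_categories:
            billed.append(attempt)

    # Any fallback credit is already reflected in the cache read and write counts.
    total = sum(attempt.get(field, 0) * price
                for attempt in billed
                for field, price in prices[attempt["model"]].items())
    return total / 1_000_000


response = {
    # Trimmed to the fields this sketch reads; the category name is a placeholder.
    "content": [{"type": "fallback", "trigger": {"category": "CATEGORY_A"}}],
    "usage": {"iterations": [
        {"model": "claude-fable-5", "input_tokens": 535, "output_tokens": 0},
        {"model": "FALLBACK_MODEL_ID", "input_tokens": 412, "output_tokens": 264},
    ]},
}

print(f"{estimate_cost(response, PRICES, set()):.6f}")           # 0.001732
print(f"{estimate_cost(response, PRICES, {'CATEGORY_A'}):.6f}")  # 0.007082
```

The two results differ by the declined attempt's 535 input tokens, which count only when its category is billed.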

## Controlling spend

* **Keep `fallbacks` on later turns:** Sticky routing then skips the first model, so you don’t pay for an attempt that’s likely to be declined.
* **Name your models:** An explicit list of fallback models tells you in advance which prices can apply. In exchange, you keep that list current yourself.
* **Cap an attempt:** Set `max_tokens` or `output_config.effort` on a `fallbacks` entry to limit how much that model writes.
* **Set the speed:** Set `speed` to `null` on a `fallbacks` entry to run that attempt at standard speed and prices.
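
A request body that applies all four controls might look like the following. This is a minimal sketch that only builds the JSON. It assumes each entry names its model in a `model` field, and the token limits, the `"low"` effort value, and the `build_body` helper are illustrative. The requests reference has the exact rules for the field.

```python
import json

# A named list, so the prices that can apply are known in advance.
FALLBACKS = [
    {
        "model": "FALLBACK_MODEL_ID",        # assumed key; placeholder model ID
        "max_tokens": 512,                   # illustrative cap for this attempt
        "output_config": {"effort": "low"},  # illustrative effort value
        "speed": None,                       # serializes to null: standard speed
    },
]


def build_body(messages):
    """Hypothetical helper: send `fallbacks` on every turn, not just the first."""
    return {
        "model": "claude-fable-5",
        "max_tokens": 1024,  # illustrative limit for the first model
        "messages": messages,
        "fallbacks": FALLBACKS,
    }


body = build_body([{"role": "user", "content": "Hello"}])
print(json.dumps(body, indent=2))
```

Building every turn through one function makes it harder to drop `fallbacks` by accident on a later turn.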

## More on server-side fallback

<CardGroup cols={2}>
  <Card title="Server-side fallback" icon="arrows-clockwise" href="https://platform.claude.com/docs/en/build-with-claude/refusals-and-fallback/server-side-fallback">
    Have the API retry a refused request on another model and return one response.
  </Card>

  <Card title="Server-side fallback troubleshooting" icon="tool" href="https://platform.claude.com/docs/en/build-with-claude/refusals-and-fallback/server-side-fallback/troubleshooting">
    Fixes for requests that didn’t fall back, responses from an unexpected model, and errors on the fallbacks field.
  </Card>
</CardGroup>

## Reference

<CardGroup cols={2}>
  <Card title="Server-side fallback requests" icon="file" href="https://platform.claude.com/docs/en/build-with-claude/refusals-and-fallback/server-side-fallback/requests">
    The rules for the fallbacks field, how each attempt’s settings resolve, and how it works with other features.
  </Card>

  <Card title="Server-side fallback responses" icon="file" href="https://platform.claude.com/docs/en/build-with-claude/refusals-and-fallback/server-side-fallback/responses">
    What a response holds after a fallback, with and without streaming, and what to send back on the next turn.
  </Card>
</CardGroup>

## Examples

<CardGroup cols={2}>
  <Card title="Streaming a response with server-side fallback" icon="lightning" href="https://platform.claude.com/docs/en/build-with-claude/refusals-and-fallback/examples/streaming-a-response-with-server-side-fallback">
    Show text as it streams, mark the point where another model takes over, and find the model that answered.
  </Card>
</CardGroup>