---
title: Server-side fallback troubleshooting
url: https://platform.claude.com/docs/en/build-with-claude/refusals-and-fallback/server-side-fallback/troubleshooting
description: Fixes for requests that didn't fall back, responses from an unexpected model, and errors on the fallbacks field.
featureMetadata:
  status: beta
  betaHeader: server-side-fallback-2026-07-01
  supportedModels:
    - claude-fable-5-2
    - claude-mythos-5-2
    - claude-fable-5-1
    - claude-mythos-5-1
    - claude-fable-5
    - claude-opus-5-6
    - claude-opus-5-5
    - claude-opus-5
    - claude-sonnet-5-6
    - claude-sonnet-5-5
  supportedPlatforms:
    Claude API: beta
    Claude Models on Google Cloud (Anthropic managed): beta
---

## The response is still a refusal

Read `stop_details` and `usage.iterations` to find the cause. The causes are listed from most to least likely:

* **A `fallback_message` entry is present:** A fallback model ran and declined too. Rephrase the request.
* **`recommended_model` names a model:** That model was rate limited or overloaded. Send the request to it directly or raise its [rate limits](https://platform.claude.com/docs/en/api/rate-limits).
* **The category is excluded:** Server-side fallback never retries some categories. [Refusal categories](https://platform.claude.com/docs/en/build-with-claude/refusals-and-fallback/reference/categories#handling-by-category) says which ones and what to do instead.
* **The request set `"default"`:** The category might have no recommended model that you can access. If your model has [permitted fallback models](https://platform.claude.com/docs/en/build-with-claude/refusals-and-fallback/reference/fallback-models#permitted-fallback-models), try [naming them in `fallbacks`](https://platform.claude.com/docs/en/build-with-claude/refusals-and-fallback/server-side-fallback#name-your-own-fallback-models).
* **The request is on a message thread:** The API [might skip a fallback model](https://platform.claude.com/docs/en/build-with-claude/message-threads#fallbacks). To fall back to a skipped model, send the full conversation without a thread.
* **The request has a schema:** Some requests with a schema get no fallback. [Structured outputs and strict tool use](https://platform.claude.com/docs/en/build-with-claude/refusals-and-fallback/server-side-fallback/responses#structured-outputs-and-strict-tool-use) lists those cases.
* **A tool call was streaming:** A refusal while a tool-use block is open in a stream isn’t retried. Retry it yourself and redeem the [fallback credit](https://platform.claude.com/docs/en/build-with-claude/fallback-credit).
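
The checks that you can read straight from the request and response might be scripted as in this minimal sketch. It assumes that each `usage.iterations` entry has a `type` field and that `recommended_model` sits inside `stop_details`. The `refusal_hints` helper is hypothetical.

```python
def refusal_hints(request: dict, response: dict) -> list[str]:
    """Hypothetical helper: list likely next steps for a refused request."""
    # Assumed shapes: each iteration has a "type", and recommended_model
    # is a field of stop_details.
    iterations = (response.get("usage") or {}).get("iterations") or []
    details = response.get("stop_details") or {}
    recommended = details.get("recommended_model")

    hints = []
    if any(entry.get("type") == "fallback_message" for entry in iterations):
        hints.append("A fallback model declined too: rephrase the request.")
    if recommended:
        hints.append(f"Send the request to {recommended} directly.")
    if request.get("fallbacks") == "default":
        hints.append("Try naming permitted models in fallbacks.")

    # The remaining causes need context that this helper doesn't inspect.
    return hints or ["Check the category, thread, schema, and streaming cases."]
```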

## The fallback model answers, and there’s no `fallback` block

Identify the turn by its `fallback_message` entry in `usage.iterations`. [Sticky routing](https://platform.claude.com/docs/en/build-with-claude/refusals-and-fallback/server-side-fallback/responses#sticky-routing) sent the turn straight to the fallback model. No model declined, so the response has no `fallback` block.
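
One way to spot such a turn is to look for a `fallback_message` entry without a matching `fallback` block. This is a sketch that assumes iterations carry a `type` field; the function name is hypothetical.

```python
def served_by_sticky_routing(response: dict) -> bool:
    """Hypothetical helper: True if a fallback model ran but nothing declined."""
    # Assumed shape: each iteration has a "type" field.
    iterations = (response.get("usage") or {}).get("iterations") or []
    ran_on_fallback = any(
        entry.get("type") == "fallback_message" for entry in iterations
    )
    # A fallback block in the content marks a model that declined.
    has_fallback_block = any(
        block.get("type") == "fallback" for block in response.get("content") or []
    )
    return ran_on_fallback and not has_fallback_block
```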

## The stream names the wrong model

Read the model from the last `fallback` block’s `to.model`. When a fallback happens partway through a stream, `message_start` has already been sent with the requested model’s name.
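
A minimal sketch of tracking the model across parsed stream events, assuming that a `fallback` block arrives in a `content_block_start` event like other content blocks. The `answering_model` helper is hypothetical.

```python
from collections.abc import Iterable
from typing import Optional


def answering_model(events: Iterable[dict]) -> Optional[str]:
    """Hypothetical helper: return the model that produced the final answer."""
    model = None
    for event in events:
        if event["type"] == "message_start":
            # Start from the model that the stream named first.
            model = event["message"]["model"]
        elif event["type"] == "content_block_start":
            # Assumption: fallback blocks open with content_block_start.
            block = event["content_block"]
            if block["type"] == "fallback":
                # Each later fallback overwrites the earlier one.
                model = block["to"]["model"]
    return model
```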

## The fallback answer ignored the effort or thinking setting

Set the field on the `fallbacks` entry. If the fallback model doesn’t support a value, it uses its own default and the API returns no error. [Settings for each attempt](https://platform.claude.com/docs/en/build-with-claude/refusals-and-fallback/server-side-fallback/requests#settings-for-each-attempt) gives the order in which settings resolve.
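
For example, a request body that sets effort on the entry might look like this sketch. The model names are placeholders, and the `effort` values are assumptions: check which values each model supports.

```python
# Placeholder model names; the effort values are assumed to be supported.
request = {
    "model": "REQUESTED_MODEL",
    "max_tokens": 1024,
    "output_config": {"effort": "high"},
    "messages": [{"role": "user", "content": "Summarize this report."}],
    "fallbacks": [
        {
            "model": "FALLBACK_MODEL",
            # Set on the entry, so it targets the fallback attempt.
            "output_config": {"effort": "medium"},
        }
    ],
}
```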

## A rate limit or overload error came back

Retry the request as [Retries](https://platform.claude.com/docs/en/api/errors#retries) describes. Only a refusal from a safety classifier triggers a fallback, so these errors come back to your client.
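
If you send requests over raw HTTP, a retry loop with exponential backoff and full jitter is one option. This sketch assumes a hypothetical `send` callable that returns a status code and a body. The attempt count and delays are illustrative.

```python
import random
import time
from collections.abc import Callable

RETRYABLE_STATUS = {429, 529}  # rate_limit_error, overloaded_error


def send_with_retries(
    send: Callable[[], tuple[int, dict]],  # hypothetical request function
    max_attempts: int = 4,
    base_delay: float = 1.0,
    sleep: Callable[[float], None] = time.sleep,
) -> tuple[int, dict]:
    """Call send, and retry rate limit and overload errors with backoff."""
    status, body = send()
    for retry in range(max_attempts - 1):
        if status not in RETRYABLE_STATUS:
            break
        # Full jitter: wait a random time up to a cap that doubles each retry.
        sleep(random.uniform(0, base_delay * 2**retry))
        status, body = send()
    return status, body
```

When the error response has a `retry-after` header, prefer its value over the computed delay.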

## Errors

Each of the following errors is a 400 `invalid_request_error` response.

### Beta is missing

```text wrap
fallbacks: Extra inputs are not permitted
```

* The request has no accepted `server-side-fallback` beta. Send `server-side-fallback-2026-07-01`.
* The platform doesn’t support the `fallbacks` field. Use [client-side fallback](https://platform.claude.com/docs/en/build-with-claude/refusals-and-fallback/client-side-fallback).
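
On the Claude API, betas go in the comma-separated `anthropic-beta` header. This sketch adds the fallback beta while keeping unrelated ones. The helper is hypothetical, and it assumes a lowercase header key and that you want only one version of this beta.

```python
FALLBACK_BETA = "server-side-fallback-2026-07-01"


def with_fallback_beta(headers: dict[str, str]) -> dict[str, str]:
    """Hypothetical helper: return a copy of headers with the fallback beta."""
    # Assumption: the header key is lowercase.
    current = (b.strip() for b in headers.get("anthropic-beta", "").split(","))
    # Keep unrelated betas and drop any existing version of this one.
    betas = [b for b in current if b and not b.startswith("server-side-fallback-")]
    betas.append(FALLBACK_BETA)
    return {**headers, "anthropic-beta": ",".join(betas)}
```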

### Model isn’t a permitted fallback

```text wrap
'{entry}' is not a valid fallback target for '{model}'. See this model's `allowed_fallback_models` on GET /v1/models/{model}.
```

The entry names a model outside the requested model’s list, the requested model itself, or a model that you can’t access. Name one of the [permitted fallback models](https://platform.claude.com/docs/en/build-with-claude/refusals-and-fallback/reference/fallback-models#permitted-fallback-models).
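
To catch the first two cases before sending, you could compare the entries with the model’s `allowed_fallback_models`. Retrieve the model with the `server-side-fallback-2026-07-01` beta to get the list; the function name is hypothetical.

```python
def invalid_targets(model_info: dict, fallbacks: list[dict]) -> list[str]:
    """Hypothetical helper: list entries that the model doesn't permit."""
    # model_info is the parsed body of GET /v1/models/{model},
    # sent with the server-side-fallback-2026-07-01 beta.
    allowed = set(model_info.get("allowed_fallback_models") or [])
    # A model can't fall back to itself.
    allowed.discard(model_info["id"])
    return [entry["model"] for entry in fallbacks if entry["model"] not in allowed]
```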

### Model has no fallback models

```text wrap
'{model}' does not support the `fallbacks` parameter.
```

The request lists fallback models for a model that has none, such as Claude Haiku 5.5. Remove `fallbacks` and retry refused requests in your client.

### Model is listed twice

```text wrap
`fallbacks[{index}].model` '{entry}' duplicates an earlier entry in the fallback chain.
```

Two entries resolve to the same model. Remove one of them.
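
Two different names could resolve to one model, so comparing strings might not be enough. A minimal sketch that keeps the first entry for each model, assuming a hypothetical `aliases` map that you maintain from alias to model ID:

```python
from typing import Optional


def dedupe_fallbacks(
    fallbacks: list[dict], aliases: Optional[dict[str, str]] = None
) -> list[dict]:
    """Hypothetical helper: keep the first entry for each resolved model."""
    aliases = aliases or {}  # assumed map of alias to model ID
    seen = set()
    unique = []
    for entry in fallbacks:
        resolved = aliases.get(entry["model"], entry["model"])
        if resolved not in seen:
            seen.add(resolved)
            unique.append(entry)  # preserves the order of the chain
    return unique
```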

### List is too long

```text wrap
fallbacks: List should have at most 3 items after validation, not {count}
```

The list has more than three entries. Keep three or fewer.

### Value isn’t a list

```text wrap
fallbacks: Input should be a valid array
```

* The request sets `"default"` with the `server-side-fallback-2026-06-01` beta. Send `server-side-fallback-2026-07-01` or use a list.
* The value is a string other than `"default"`. Send `"default"` or a list of entries.
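
A local check of the value’s shape, including the three-entry limit, might look like this sketch. The function and its messages are hypothetical, and it covers only the rules on this page.

```python
from typing import Optional

MAX_FALLBACKS = 3


def fallbacks_value_error(value: object, beta: str) -> Optional[str]:
    """Hypothetical helper: describe a problem with the value, or return None."""
    if isinstance(value, list):
        return None if len(value) <= MAX_FALLBACKS else "Keep three or fewer entries."
    if value != "default":
        return 'Send "default" or a list of entries.'
    if beta == "server-side-fallback-2026-06-01":
        # This beta version accepts only a list.
        return "Send server-side-fallback-2026-07-01 or use a list."
    return None
```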

### Entry has an unsupported field

```text wrap
fallbacks.{index}: '{field}' is not a supported field. Supported: model, max_tokens, output_config, speed, thinking.
```

An entry sets a field that only the top-level request can set. Remove it from the entry.
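
A short sketch that finds such fields, using the supported list from the error message. The function name is hypothetical, and the list could change in a later beta.

```python
# Copied from the error message; assumed current for this beta.
ENTRY_FIELDS = {"model", "max_tokens", "output_config", "speed", "thinking"}


def unsupported_fields(fallbacks: list[dict]) -> dict[int, list[str]]:
    """Hypothetical helper: map each entry index to its unsupported fields."""
    problems = {}
    for index, entry in enumerate(fallbacks):
        extra = sorted(set(entry) - ENTRY_FIELDS)
        if extra:
            problems[index] = extra
    return problems
```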

### Entry sets `between_tools`

```text wrap
fallbacks.{index}.thinking: `thinking.type` "between_tools" cannot be set on a fallback entry; set it on the top-level `thinking` instead
```

An entry’s own `thinking` has the type `between_tools`. Set that type on the request’s top-level `thinking`, or give the entry another type.
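
The first fix might be applied as in this sketch, which moves the setting from the entries to the request. The helper is hypothetical, and it assumes that replacing the top-level `thinking` is acceptable.

```python
import copy


def hoist_between_tools(request: dict) -> dict:
    """Hypothetical helper: move between_tools thinking to the top level."""
    fixed = copy.deepcopy(request)  # leave the caller's request unchanged
    fallbacks = fixed.get("fallbacks")
    if not isinstance(fallbacks, list):
        return fixed  # "default" or missing: no entries to fix
    for entry in fallbacks:
        if (entry.get("thinking") or {}).get("type") == "between_tools":
            # Assumption: overwriting the request's thinking is acceptable.
            fixed["thinking"] = entry.pop("thinking")
    return fixed
```

A top-level setting also applies to the requested model. If you don’t want that, change the entry’s type instead.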

### Override isn’t valid

```text wrap
the effective fallback request for '{entry}' is invalid with `fallbacks[].{field}` overridden: {reason}
```

The request, with the entry’s settings applied, isn’t valid for that model. Change the entry’s field as `{reason}` says.
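
To see roughly what the API validated, you could lay the entry’s fields over the request. This sketch follows the `server-side-fallback-2026-07-01` rules: `output_config` on an entry combines field by field, and `null` unsets a value, except for `max_tokens`, where it counts as not set. It doesn’t account for request values that the fallback model doesn’t support, which fall to that model’s default. The helper is hypothetical.

```python
def effective_request(request: dict, index: int) -> dict:
    """Hypothetical helper: approximate the request for one fallback entry."""
    entry = request["fallbacks"][index]
    base = {key: value for key, value in request.items() if key != "fallbacks"}
    for key, value in entry.items():
        if value is None:
            # null unsets the value. For max_tokens, it counts as not set.
            if key != "max_tokens":
                base.pop(key, None)
        elif key == "output_config":
            # output_config combines field by field.
            base[key] = {**(base.get(key) or {}), **value}
        else:
            base[key] = value
    return base
```

Compare the result with `{reason}` to find the override that conflicts with the rest of the request.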

### Batch request

```text wrap
requests[{index}] (custom_id='{custom_id}'): The `fallbacks` parameter is not supported for batch requests.
```

A request in the batch sets `fallbacks`, so the whole batch is rejected. Remove the field and follow [Retrying refused batch requests](https://platform.claude.com/docs/en/build-with-claude/refusals-and-fallback/examples/retrying-refused-batch-requests).
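
Because one request is enough to reject the batch, it can help to strip the field from all of them before submitting. A minimal sketch, assuming the usual `custom_id` and `params` shape for batch requests; the function name is hypothetical.

```python
def strip_fallbacks(batch_requests: list[dict]) -> list[dict]:
    """Hypothetical helper: copy the batch without any fallbacks field."""
    # Assumed shape: each item has custom_id and params.
    return [
        {
            **item,
            "params": {
                key: value
                for key, value in item["params"].items()
                if key != "fallbacks"
            },
        }
        for item in batch_requests
    ]
```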

### Microsoft Foundry request

```text wrap
The `fallbacks` parameter is not supported for Azure AI Foundry requests.
```

Server-side fallback isn’t available on Microsoft Foundry, which the error message calls Azure AI Foundry. Use [client-side fallback](https://platform.claude.com/docs/en/build-with-claude/refusals-and-fallback/client-side-fallback) or your own retry logic.

### Fallback block isn’t accepted

```text wrap
messages.{i}.content.{j}: Input tag 'fallback' found using 'type' does not match any of the expected tags: {tags}
```

The conversation history has a `fallback` block, but the request has no `server-side-fallback` beta. Send the beta on every request in the conversation.
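
If different parts of your code continue the same conversation, a guard like this sketch can tell whether the history needs the beta. The function name is hypothetical.

```python
def history_needs_fallback_beta(messages: list[dict]) -> bool:
    """Hypothetical helper: True if any message holds a fallback block."""
    for message in messages:
        content = message["content"]
        if isinstance(content, str):
            continue  # plain string content has no blocks
        if any(block.get("type") == "fallback" for block in content):
            return True
    return False
```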

## Debugging tips

* **Read the attempts:** `usage.iterations` lists each model that ran, in order. The `fallback` blocks give the category of each refusal.
* **Check the list:** Retrieve the model (`GET /v1/models/{model}`) with the beta header to see its `allowed_fallback_models`.
* **Ask for help:** Send support the [request ID](https://platform.claude.com/docs/en/api/errors#request-id) and the response’s `stop_details`.
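
These details can be gathered into one record for your logs or a support request. This sketch assumes a lowercase `request-id` key in the response headers and copies the other values as they are. The helper and its output keys are hypothetical.

```python
def debug_record(headers: dict[str, str], response: dict) -> dict:
    """Hypothetical helper: collect the fields that explain a fallback."""
    return {
        # Assumption: header keys are lowercase.
        "request_id": headers.get("request-id"),
        "stop_details": response.get("stop_details"),
        # Each model that ran, in order.
        "iterations": (response.get("usage") or {}).get("iterations") or [],
        # Whole blocks, so the refusal categories are kept.
        "fallback_blocks": [
            block
            for block in response.get("content") or []
            if block.get("type") == "fallback"
        ],
    }
```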

## More on server-side fallback

<CardGroup cols={2}>
  <Card title="Server-side fallback" icon="arrows-clockwise" href="https://platform.claude.com/docs/en/build-with-claude/refusals-and-fallback/server-side-fallback">
    Have the API retry a refused request on another model and return one response.
  </Card>

  <Card title="Server-side fallback pricing" icon="coins" href="https://platform.claude.com/docs/en/build-with-claude/refusals-and-fallback/server-side-fallback/pricing">
    How each attempt of a request is billed, and where the response reports it.
  </Card>
</CardGroup>

## Reference

<CardGroup cols={2}>
  <Card title="Server-side fallback requests" icon="file" href="https://platform.claude.com/docs/en/build-with-claude/refusals-and-fallback/server-side-fallback/requests">
    The rules for the fallbacks field, how each attempt’s settings resolve, and how it works with other features.
  </Card>

  <Card title="Server-side fallback responses" icon="file" href="https://platform.claude.com/docs/en/build-with-claude/refusals-and-fallback/server-side-fallback/responses">
    What a response holds after a fallback, with and without streaming, and what to send back on the next turn.
  </Card>
</CardGroup>

## Examples

<CardGroup cols={2}>
  <Card title="Streaming a response with server-side fallback" icon="lightning" href="https://platform.claude.com/docs/en/build-with-claude/refusals-and-fallback/examples/streaming-a-response-with-server-side-fallback">
    Show text as it streams, mark the point where another model takes over, and find the model that answered.
  </Card>
</CardGroup>
