---
title: Client-side fallback troubleshooting
url: https://platform.claude.com/docs/en/build-with-claude/refusals-and-fallback/client-side-fallback/troubleshooting
description: Fixes for refusals that the middleware didn't retry and for errors on the retry.
featureMetadata:
  status: beta
  supportedModels:
    - claude-fable-5-2
    - claude-mythos-5-2
    - claude-fable-5-1
    - claude-mythos-5-1
    - claude-fable-5
    - claude-mythos-5
    - claude-opus-5-6
    - claude-opus-5-5
    - claude-opus-5
    - claude-sonnet-5-6
    - claude-sonnet-5-5
    - claude-haiku-5-5
  supportedPlatforms:
    Claude API: beta
    Amazon Bedrock: beta
    Amazon Bedrock (bedrock-runtime): beta
    Claude Platform on AWS: beta
    Claude Models on Google Cloud (Anthropic managed): beta
    Claude Models on Google Cloud (Google managed): beta
    Microsoft Foundry: beta
---

## The middleware never retries

Call a beta Messages method, such as `client.beta.messages.create`. The middleware passes calls outside the beta namespace through untouched. Also check that the fallback list has at least one entry, because an empty list turns the middleware off.
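
The following minimal sketch models the two conditions that must both hold before a retry can happen. `middleware_can_retry` is a hypothetical helper, not an SDK function, and describing a call by its dotted method path is an assumption made for illustration.

```python
def middleware_can_retry(method_path: str, fallback_models: list[str]) -> bool:
    """Hypothetical helper, not part of any SDK."""
    # Assumption: a call is described by its dotted method path.
    in_beta_namespace = method_path.startswith("client.beta.")
    # An empty fallback list turns the middleware off.
    has_fallbacks = len(fallback_models) > 0
    return in_beta_namespace and has_fallbacks


models = ["claude-sonnet-5-6"]
print(middleware_can_retry("client.beta.messages.create", models))  # True
print(middleware_can_retry("client.messages.create", models))  # False
print(middleware_can_retry("client.beta.messages.create", []))  # False
```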

## A stream ended in a refusal, with fallback models left

Retry the request without streaming, or handle the refusal yourself. In a stream, the middleware needs a credit token to continue on a fallback model, and some refusals don’t include one. [Client-side fallback reference](https://platform.claude.com/docs/en/build-with-claude/refusals-and-fallback/client-side-fallback/reference#streaming) lists the cases for each SDK.
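
One way to retry without streaming is sketched here. `send` is a hypothetical stand-in for a client that has the middleware, and the sketch assumes that it returns the final message as a dictionary whose `stop_reason` is `"refusal"` when the model refuses. `fake_send` simulates a stream that ends in a refusal.

```python
from typing import Callable


def send_with_nonstreaming_retry(send: Callable[[dict], dict], request: dict) -> dict:
    """Hypothetical helper: stream first, then resend without streaming on a refusal."""
    response = send({**request, "stream": True})
    # Assumption: a refusal is reported as stop_reason == "refusal".
    if response["stop_reason"] != "refusal":
        return response
    # Resend the same request with streaming turned off.
    return send({**request, "stream": False})


def fake_send(request: dict) -> dict:
    """Hypothetical client: refuses in a stream, falls back otherwise."""
    if request["stream"]:
        return {"model": request["model"], "stop_reason": "refusal"}
    return {"model": "claude-sonnet-5-6", "stop_reason": "end_turn"}


result = send_with_nonstreaming_retry(fake_send, {"model": "claude-opus-5-6"})
print(result["model"])  # claude-sonnet-5-6
```

If your app already displayed part of the refused stream, you might want to replace that text with the second response instead of appending to it.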

## Every turn goes to the first model again

Pass the same state object with every request in the conversation. Without it, nothing records which model answered, so each turn starts from the first model.
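
This simplified model shows why the shared state matters. `FallbackState` and `send_turn` are hypothetical names, and the sketch assumes that the state stores the position of the model that last answered.

```python
from dataclasses import dataclass
from typing import Optional


@dataclass
class FallbackState:
    """Hypothetical state. Assumption: it stores a position in the model list."""
    index: int = 0


def send_turn(
    models: list[str], refusing: set[str], state: Optional[FallbackState] = None
) -> list[str]:
    """Hypothetical turn: return the models tried, in order."""
    start = state.index if state is not None else 0
    tried = []
    for index in range(start, len(models)):
        tried.append(models[index])
        if models[index] not in refusing:
            if state is not None:
                state.index = index  # Remember which model answered.
            break
    return tried


models = ["claude-opus-5-6", "claude-sonnet-5-6"]
refusing = {"claude-opus-5-6"}

# Without state, both turns start at the first model.
stateless = [send_turn(models, refusing) for _ in range(2)]

# With one shared state, the second turn starts at the model that answered.
state = FallbackState()
stateful = [send_turn(models, refusing, state) for _ in range(2)]

print(stateless[1])  # ['claude-opus-5-6', 'claude-sonnet-5-6']
print(stateful[1])  # ['claude-sonnet-5-6']
```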

## The SDK says that `fallbacks` isn’t supported with the middleware

Remove `fallbacks` from the request, or send the request from a client that has no middleware. `fallbacks` and the middleware do the same job, so the SDK raises an error before it sends a request that uses both.
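
Both fixes are sketched here on a request held as a dictionary. `without_fallbacks`, `pick_client`, and the client labels are hypothetical, and the `fallbacks` value is a placeholder.

```python
def without_fallbacks(request: dict) -> dict:
    """Hypothetical fix 1: copy the request without its fallbacks field."""
    return {key: value for key, value in request.items() if key != "fallbacks"}


def pick_client(request: dict, plain_client, middleware_client):
    """Hypothetical fix 2: keep the field, and avoid the middleware."""
    return plain_client if "fallbacks" in request else middleware_client


request = {
    "model": "claude-opus-5-6",
    "fallbacks": ...,  # Placeholder for your fallbacks value.
}

print(without_fallbacks(request))  # {'model': 'claude-opus-5-6'}
# Strings stand in for real client objects.
print(pick_client(request, "plain", "middleware"))  # plain
```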

## The retry fails with a 400 error

On the fallback entry, set the field named in the error to a different value, or to `null` to remove it. The retry sends your original settings, and the fallback model might not accept them. `speed: "fast"` is a common cause, and [Fallback with fast mode](https://platform.claude.com/docs/en/build-with-claude/refusals-and-fallback/reference/fast-mode#client-side-fallback) has the fix. For `thread_fingerprint_mismatch`, follow [Message threads](https://platform.claude.com/docs/en/build-with-claude/refusals-and-fallback/client-side-fallback/reference#message-threads) in the client-side fallback reference.
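
A minimal sketch of how an entry could override the original settings follows. `build_retry` is a hypothetical helper, and Python’s `None` stands for `null`. The `max_tokens` field and its values are only for illustration.

```python
def build_retry(original: dict, entry: dict) -> dict:
    """Hypothetical helper."""
    retry = dict(original)  # The retry starts from your original settings.
    for field, value in entry.items():
        if value is None:
            retry.pop(field, None)  # null removes the field.
        else:
            retry[field] = value  # Any other value replaces it.
    return retry


original = {"model": "claude-opus-5-5", "max_tokens": 1024, "speed": "fast"}

# With only a model on the entry, speed carries over to the fallback model.
carried = build_retry(original, {"model": "claude-opus-4-8"})

# With speed set to null, the retry leaves it out.
removed = build_retry(original, {"model": "claude-opus-4-8", "speed": None})

print("speed" in carried, "speed" in removed)  # True False
```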

## An entry’s settings are ignored in a stream

Set the value on the request itself, or turn off streaming for that request. In a stream, the TypeScript, C#, Java, and Ruby SDKs apply only `model` and `speed` from an entry.
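
This sketch models the rule for those SDKs so that you can see which settings reach the retry. It isn’t code from any SDK: `apply_entry` is hypothetical, and `max_tokens` is an example of a setting other than `model` and `speed`.

```python
STREAM_FIELDS = {"model", "speed"}


def apply_entry(request: dict, entry: dict, streaming: bool) -> dict:
    """Hypothetical model of how entry settings reach the retry."""
    if streaming:
        # Keep only the fields that apply in a stream.
        entry = {key: value for key, value in entry.items() if key in STREAM_FIELDS}
    return {**request, **entry}


request = {"model": "claude-opus-5-6", "max_tokens": 1024}
entry = {"model": "claude-opus-4-8", "max_tokens": 4096}

print(apply_entry(request, entry, streaming=True)["max_tokens"])  # 1024
print(apply_entry(request, entry, streaming=False)["max_tokens"])  # 4096

# Setting the value on the request makes it survive in a stream.
fixed = {**request, "max_tokens": 4096}
print(apply_entry(fixed, entry, streaming=True)["max_tokens"])  # 4096
```

A value set on the request also applies to the first model, so turning off streaming might be the better choice when only the fallback model should get it.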

## The SDK says that the state’s index is out of bounds

Use a separate state object for each client. This error means that the state was shared with a middleware that has a longer fallback list, so the index it recorded doesn’t exist in the shorter list.
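
The following sketch reproduces the failure and shows one way to keep states apart. `FallbackState`, `pinned_model`, and `state_for` are hypothetical, and the sketch assumes that the state holds an index into the fallback list.

```python
from dataclasses import dataclass


@dataclass
class FallbackState:
    """Hypothetical state. Assumption: it holds an index into the fallback list."""
    index: int = 0


def pinned_model(fallback_models: list[str], state: FallbackState) -> str:
    """Hypothetical lookup: raises IndexError when the index is past the end."""
    return fallback_models[state.index]


short_list = ["claude-sonnet-5-6"]

# A middleware with three entries recorded index 2 in this shared state.
shared = FallbackState(index=2)
try:
    pinned_model(short_list, shared)
    failed = False
except IndexError:
    failed = True

# Fix: keep one state per client and conversation.
states: dict[tuple[str, str], FallbackState] = {}


def state_for(client_name: str, conversation_id: str) -> FallbackState:
    """Hypothetical registry: return the existing state, or create one."""
    return states.setdefault((client_name, conversation_id), FallbackState())


print(failed)  # True
print(pinned_model(short_list, state_for("short", "chat-1")))  # claude-sonnet-5-6
```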

## Debugging tips

* **Read the response:** `model` and the `fallback` blocks show which models ran.
* **Read the usage:** To [check that the credit applied](https://platform.claude.com/docs/en/build-with-claude/fallback-credit#check-that-the-credit-applied), read `usage.fallback_credit` on a non-streaming response.
* **Log each attempt:** [SDK middleware](https://platform.claude.com/docs/en/cli-sdks-libraries/middleware) that’s registered after the fallback middleware sees every request, including each retry.
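
This sketch shows why registration order matters for logging. All three functions are hypothetical stand-ins, not the SDK’s middleware interface. Middleware registered after the fallback middleware sees every request, and a refusal is reported as `stop_reason` equal to `"refusal"`.

```python
from typing import Callable

Handler = Callable[[dict], dict]


def fallback(models: list[str], next_handler: Handler) -> Handler:
    """Hypothetical fallback middleware: retry a refusal on each model in turn."""
    def handle(request: dict) -> dict:
        response = next_handler(request)
        for model in models:
            if response["stop_reason"] != "refusal":
                break
            response = next_handler({**request, "model": model})
        return response
    return handle


def logger(log: list[str], next_handler: Handler) -> Handler:
    """Hypothetical logging middleware: record the model of each request it sees."""
    def handle(request: dict) -> dict:
        log.append(request["model"])
        return next_handler(request)
    return handle


def fake_api(request: dict) -> dict:
    """Hypothetical API: one model always refuses."""
    refused = request["model"] == "claude-opus-5-6"
    return {"stop_reason": "refusal" if refused else "end_turn"}


request = {"model": "claude-opus-5-6"}
models = ["claude-opus-4-8"]

# Logger before the fallback middleware: it sees only the original request.
before: list[str] = []
logger(before, fallback(models, fake_api))(request)

# Logger after the fallback middleware: it sees the retry too.
after: list[str] = []
fallback(models, logger(after, fake_api))(request)

print(before)  # ['claude-opus-5-6']
print(after)  # ['claude-opus-5-6', 'claude-opus-4-8']
```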

## More on client-side fallback

<CardGroup cols={2}>
  <Card title="Client-side fallback" icon="code" href="https://platform.claude.com/docs/en/build-with-claude/refusals-and-fallback/client-side-fallback">
    Have the SDK retry a refused request on the models that you list.
  </Card>
</CardGroup>

## Reference

<CardGroup cols={2}>
  <Card title="Client-side fallback reference" icon="file" href="https://platform.claude.com/docs/en/build-with-claude/refusals-and-fallback/client-side-fallback/reference">
    The middleware’s names and options in each SDK, its retry rules, and how it differs by language.
  </Card>
</CardGroup>
