---
title: Recovering from a rejected fallback credit retry
url: https://platform.claude.com/docs/en/build-with-claude/refusals-and-fallback/examples/recovering-from-a-rejected-fallback-credit-retry
description: Step down through simpler retries when the API rejects a credit token, without running server tools twice.
featureMetadata:
  status: beta
  betaHeader: fallback-credit-2026-07-01
  supportedModels:
    - claude-fable-5-2
    - claude-mythos-5-2
    - claude-fable-5-1
    - claude-mythos-5-1
    - claude-fable-5
    - claude-opus-5-6
    - claude-opus-5-5
    - claude-opus-5
    - claude-sonnet-5-6
    - claude-sonnet-5-5
  supportedPlatforms:
    Claude API: beta
    Amazon Bedrock:
      availability: beta
      note: On Claude Models on Google Cloud (Google managed) and Amazon Bedrock, the token is bound to your caller identity (there are no workspaces).
    Amazon Bedrock (bedrock-runtime):
      availability: beta
      note: On Claude Models on Google Cloud (Google managed) and Amazon Bedrock, the token is bound to your caller identity (there are no workspaces).
    Claude Platform on AWS: beta
    Claude Models on Google Cloud (Anthropic managed): beta
    Claude Models on Google Cloud (Google managed):
      availability: beta
      note: On Claude Models on Google Cloud (Google managed) and Amazon Bedrock, the token is bound to your caller identity (there are no workspaces).
    Microsoft Foundry: beta
---

[Fallback credit](https://platform.claude.com/docs/en/build-with-claude/fallback-credit) bills a retry on another model at cache read prices when the retry sends the refusal’s credit token. Most retries redeem the token on the first try. When the API rejects a retry with a 400 error, send a simpler one so that the user still gets an answer.
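
To get a rough sense of what the token is worth, you can compare a retry’s input cost with and without it. This is a minimal sketch. The `input_cost` helper and the token count are hypothetical placeholders, the prices are Claude Opus 4.8’s 5-minute cache write and cache read prices, and it assumes that a retry without the credit pays the cache write price for the whole conversation.

```python
def input_cost(tokens: int, price_per_mtok: float) -> float:
    """Return the cost of `tokens` input tokens at a price per million tokens."""
    return tokens * price_per_mtok / 1_000_000


# Claude Opus 4.8 prices per million tokens (5-minute cache write, cache read)
CACHE_WRITE_PRICE = 6.25
CACHE_READ_PRICE = 0.50
# Assumption: a made-up conversation size
conversation_tokens = 200_000

# With the token, the conversation is billed at the cache read price
with_credit = input_cost(conversation_tokens, CACHE_READ_PRICE)
# Assumption: without it, the whole conversation is written to the cache again
without_credit = input_cost(conversation_tokens, CACHE_WRITE_PRICE)

print(f"with credit: ${with_credit:.2f}, without: ${without_credit:.2f}")
# with credit: $0.10, without: $1.25
```

The gap grows with the conversation’s length, so it’s worth trying the retries that keep the token before the one that drops it.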

## Try three retries in order

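First continue the partial response with the token, then resend the original request with the token, then resend it with no token. Move to the next retry only when the previous one returns a 400 error. Skip the last retry when server tools have already run, because it would run them again.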

<CodeGroup exclude="shell">
  ```python Python
  import anthropic
  from anthropic.types.beta import BetaContentBlock, BetaMessage, BetaMessageParam

  client = anthropic.Anthropic()
  messages: list[BetaMessageParam] = [
      {"role": "user", "content": "How do I prevent buffer overflows in C?"}
  ]


  def send(
      model: str, messages: list[BetaMessageParam], token: str | None = None
  ) -> BetaMessage:
      return client.beta.messages.create(
          model=model,
          max_tokens=1024,
          cache_control={"type": "ephemeral"},
          messages=messages,
          fallback_credit_token=token or anthropic.omit,
          betas=["fallback-credit-2026-07-01"],
      )


  # Build the assistant turn to continue: drop tool_use blocks, trim trailing whitespace
  def continuation(content: list[BetaContentBlock]) -> BetaMessageParam:
      blocks = [block for block in content if block.type != "tool_use"]
      if blocks and blocks[-1].type == "text":
          blocks[-1] = blocks[-1].model_copy(update={"text": blocks[-1].text.rstrip()})
      return {"role": "assistant", "content": blocks}


  response = send("claude-opus-5-5", messages)
  details = response.stop_details
  if details and details.type == "refusal":
      token = details.fallback_credit_token
      attempts: list[tuple[list[BetaMessageParam], str | None]] = []
      if token:
          if details.fallback_has_prefill_claim is not False:
              attempts.append(([*messages, continuation(response.content)], token))
          attempts.append((messages, token))
      # A retry with no token would run server tools again
      types = {block.type for block in response.content}
      if types.isdisjoint({"server_tool_use", "mcp_tool_use"}):
          attempts.append((messages, None))

      numbered = enumerate(attempts, start=1)
      for index, (retry_messages, retry_token) in numbered:
          try:
              response = send("claude-opus-4-8", retry_messages, retry_token)
              break
          except anthropic.BadRequestError:
              if index == len(attempts):
                  raise
  print(response.model)
  ```

  ```typescript TypeScript
  import Anthropic from "@anthropic-ai/sdk";

  const client = new Anthropic();
  const request: Anthropic.Beta.MessageCreateParamsNonStreaming = {
    model: "claude-opus-5-5",
    max_tokens: 1024,
    cache_control: { type: "ephemeral" },
    messages: [{ role: "user", content: "How do I prevent buffer overflows in C?" }],
    betas: ["fallback-credit-2026-07-01"]
  };

  // Build the assistant turn to continue: drop tool_use blocks, trim trailing whitespace
  function continuation(
    content: Anthropic.Beta.BetaContentBlock[]
  ): Anthropic.Beta.BetaMessageParam {
    const blocks = content.filter((block) => block.type !== "tool_use");
    const last = blocks.at(-1);
    if (last?.type === "text") {
      blocks[blocks.length - 1] = { ...last, text: last.text.trimEnd() };
    }
    return { role: "assistant", content: blocks };
  }

  let response = await client.beta.messages.create(request);
  const details = response.stop_details;
  if (details?.type === "refusal") {
    const plain = { ...request, model: "claude-opus-4-8" };
    const attempts: (typeof request)[] = [];
    if (details.fallback_credit_token) {
      const withToken = {
        ...plain,
        fallback_credit_token: details.fallback_credit_token
      };
      if (details.fallback_has_prefill_claim !== false) {
        const messages = [...request.messages, continuation(response.content)];
        attempts.push({ ...withToken, messages });
      }
      attempts.push(withToken);
    }
    // A retry with no token would run server tools again
    const ranTools = response.content.some(
      (block) => block.type === "server_tool_use" || block.type === "mcp_tool_use"
    );
    if (!ranTools) {
      attempts.push(plain);
    }

    for (const [index, attempt] of attempts.entries()) {
      try {
        response = await client.beta.messages.create(attempt);
        break;
      } catch (error) {
        if (!(error instanceof Anthropic.BadRequestError)) {
          throw error;
        }
        if (index === attempts.length - 1) {
          throw error;
        }
      }
    }
  }
  console.log(response.model);
  ```

  ```csharp C#
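  using System.Text.Json;
  using System.Text.Json.Nodes;
  // Assumption: these Anthropic namespaces match your SDK version
  using Anthropic;
  using Anthropic.Exceptions;
  using Anthropic.Models.Beta;
  using Anthropic.Models.Beta.Messages;
  using Model = Anthropic.Models.Messages.Model;

  AnthropicClient client = new();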
  MessageCreateParams request = new()
  {
      Model = Model.ClaudeOpus5_5,
      MaxTokens = 1024,
      CacheControl = new BetaCacheControlEphemeral(),
      Messages =
      [
          new BetaUserMessageParam
          {
              Content = "How do I prevent buffer overflows in C?",
          },
      ],
      Betas = [AnthropicBeta.FallbackCredit2026_07_01],
  };

  // Build the assistant turn to continue: drop tool_use blocks, trim trailing whitespace
  static BetaMessageParam Continuation(BetaMessage refused)
  {
      var blocks = JsonArray.Create(refused.RawData["content"])!;
      blocks.RemoveAll(block => (string?)block?["type"] == "tool_use");
      if (blocks is [.., JsonObject last]
          && (string?)last["type"] == "text")
          last["text"] = ((string)last["text"]!).TrimEnd();
      return new BetaAssistantMessageParam
      {
          Content = new BetaMessageContentParam(
              JsonSerializer.SerializeToElement(blocks)),
      };
  }

  var response = await client.Beta.Messages.Create(request);
  if (response.StopDetails is { } stop
      && stop.TryPickRefusal(out var details))
  {
      var plain = request with { Model = Model.ClaudeOpus4_8 };
      List<MessageCreateParams> attempts = [];
      if (details.FallbackCreditToken is string token)
      {
          var withToken = plain with { FallbackCreditToken = token };
          if (details.FallbackHasPrefillClaim is not false)
              attempts.Add(
                  withToken with
                  {
                      Messages =
                      [
                          .. request.Messages,
                          Continuation(response),
                      ],
                  }
              );
          attempts.Add(withToken);
      }
      // A retry with no token would run server tools again
      var ranTools = response.Content.Any(block =>
          block.TryPickServerToolUse(out _)
          || block.TryPickMcpToolUse(out _)
      );
      if (!ranTools)
          attempts.Add(plain);

      foreach (var (index, attempt) in attempts.Index())
      {
          try
          {
              response = await client.Beta.Messages.Create(attempt);
              break;
          }
          catch (AnthropicBadRequestException)
              when (index < attempts.Count - 1) { }
      }
  }
  Console.WriteLine(response.Model.Raw());
  ```

  ```go Go
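  package main

  import (
  	"context"
  	"errors"
  	"fmt"
  	"log"
  	"slices"
  	"strings"
  	"unicode"

  	"github.com/anthropics/anthropic-sdk-go/v2"
  )

  // continuation builds the assistant turn to continue: it drops tool_use
  // blocks and trims trailing whitespace.
  func continuation(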
  	refused *anthropic.BetaMessage,
  ) anthropic.BetaMessageParam {
  	turn := refused.ToParam()
  	blocks := slices.DeleteFunc(turn.OfAssistant.Content,
  		func(block anthropic.BetaContentBlockParamUnion) bool {
  			return block.OfToolUse != nil
  		})
  	if len(blocks) > 0 {
  		if text := blocks[len(blocks)-1].OfText; text != nil {
  			text.Text = strings.TrimRightFunc(text.Text, unicode.IsSpace)
  		}
  	}
  	turn.OfAssistant.Content = blocks
  	return turn
  }

  func main() {
  	ctx := context.Background()
  	client := anthropic.NewClient()
  	request := anthropic.BetaMessageNewParams{
  		Model:        anthropic.ModelClaudeOpus5_5,
  		MaxTokens:    1024,
  		CacheControl: anthropic.NewBetaCacheControlEphemeralParam(),
  		Messages: []anthropic.BetaMessageParam{
  			anthropic.NewBetaUserMessage(
  				anthropic.NewBetaTextBlock(
  					"How do I prevent buffer overflows in C?",
  				),
  			),
  		},
  		Betas: []anthropic.AnthropicBeta{
  			anthropic.AnthropicBetaFallbackCredit2026_07_01,
  		},
  	}

  	response, err := client.Beta.Messages.New(ctx, request)
  	if err != nil {
  		log.Fatal(err)
  	}
  	if response.StopReason == anthropic.BetaStopReasonRefusal {
  		details := response.StopDetails
  		plain := request
  		plain.Model = anthropic.ModelClaudeOpus4_8
  		var attempts []anthropic.BetaMessageNewParams
  		if token := details.FallbackCreditToken; token != "" {
  			withToken := plain
  			credit := anthropic.String(token)
  			withToken.FallbackCreditToken.OfString = credit
  			if details.FallbackHasPrefillClaim ||
  				!details.JSON.FallbackHasPrefillClaim.Valid() {
  				continued := withToken
  				continued.Messages = append(
  					slices.Clone(request.Messages),
  					continuation(response),
  				)
  				attempts = append(attempts, continued)
  			}
  			attempts = append(attempts, withToken)
  		}
  		// A retry with no token would run server tools again
  		ranTools := slices.ContainsFunc(response.Content,
  			func(block anthropic.BetaContentBlockUnion) bool {
  				return block.Type == "server_tool_use" ||
  					block.Type == "mcp_tool_use"
  			})
  		if !ranTools {
  			attempts = append(attempts, plain)
  		}

  		for index, attempt := range attempts {
  			retried, err := client.Beta.Messages.New(ctx, attempt)
  			if err == nil {
  				response = retried
  				break
  			}
  			apiErr, ok := errors.AsType[*anthropic.Error](err)
  			if !ok || apiErr.StatusCode != 400 ||
  				index == len(attempts)-1 {
  				log.Fatal(err)
  			}
  		}
  	}
  	fmt.Println(response.Model)
  }
  ```

  ```java Java
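  // Assumption: these packages match your SDK version
  import com.anthropic.client.AnthropicClient;
  import com.anthropic.client.okhttp.AnthropicOkHttpClient;
  import com.anthropic.errors.BadRequestException;
  import com.anthropic.models.beta.AnthropicBeta;
  import com.anthropic.models.beta.messages.*;
  import com.anthropic.models.messages.Model;

  // Build the assistant turn to continue: drop tool_use blocks, trim trailing whitespace
  List<BetaContentBlockParam> continuation(BetaMessage refused) {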
      List<BetaContentBlockParam> blocks = new ArrayList<>(
          refused.content().stream()
              .filter(block -> !block.isToolUse())
              .map(BetaContentBlock::toParam)
              .toList());
      if (!blocks.isEmpty() && blocks.getLast().isText()) {
          var last = blocks.removeLast().asText();
          blocks.add(BetaContentBlockParam.ofText(
              last.toBuilder().text(last.text().stripTrailing()).build()));
      }
      return blocks;
  }

  void main() {
      AnthropicClient client = AnthropicOkHttpClient.fromEnv();
      MessageCreateParams request = MessageCreateParams.builder()
          .model(Model.CLAUDE_OPUS_5_5)
          .maxTokens(1024)
          .cacheControl(BetaCacheControlEphemeral.builder().build())
          .addUserMessage("How do I prevent buffer overflows in C?")
          .addBeta(AnthropicBeta.FALLBACK_CREDIT_2026_07_01)
          .build();

      BetaMessage response = client.beta().messages().create(request);
      var refusal =
          response.stopDetails().flatMap(BetaStopDetails::refusal);
      if (refusal.orElse(null) instanceof BetaRefusalStopDetails details) {
          MessageCreateParams plain = request.toBuilder()
              .model(Model.CLAUDE_OPUS_4_8)
              .build();
          List<MessageCreateParams> attempts = new ArrayList<>();
          if (details.fallbackCreditToken().orElse(null)
                  instanceof String token) {
              MessageCreateParams withToken = plain.toBuilder()
                  .fallbackCreditToken(token)
                  .build();
              if (details.fallbackHasPrefillClaim().orElse(true)) {
                  attempts.add(withToken.toBuilder()
                      .addAssistantMessageOfContentBlockParams(
                          continuation(response))
                      .build());
              }
              attempts.add(withToken);
          }
          // A retry with no token would run server tools again
          boolean ranTools = response.content().stream()
              .anyMatch(block ->
                  block.isServerToolUse() || block.isMcpToolUse());
          if (!ranTools) {
              attempts.add(plain);
          }

          for (MessageCreateParams attempt : attempts) {
              try {
                  response = client.beta().messages().create(attempt);
                  break;
              } catch (BadRequestException error) {
                  if (attempt == attempts.getLast()) {
                      throw error;
                  }
              }
          }
      }
      IO.println(response.model().asString());
  }
  ```

  ```php PHP
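  <?php

  // Assumption: these namespaces match your SDK version, installed with Composer
  use Anthropic\Beta\AnthropicBeta;
  use Anthropic\Beta\Messages\BetaAssistantMessageParam;
  use Anthropic\Beta\Messages\BetaMessage;
  use Anthropic\Client;
  use Anthropic\Messages\Model;

  require __DIR__ . '/vendor/autoload.php';

  $client = new Client();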
  $request = [
      'model' => Model::CLAUDE_OPUS_5_5,
      'maxTokens' => 1024,
      'cacheControl' => ['type' => 'ephemeral'],
      'messages' => [
          [
              'role' => 'user',
              'content' => 'How do I prevent buffer overflows in C?',
          ],
      ],
      'betas' => [AnthropicBeta::FALLBACK_CREDIT_2026_07_01],
  ];

  // Build the assistant turn to continue: drop tool_use blocks, trim trailing whitespace
  $continuation = function (BetaMessage $refused): BetaAssistantMessageParam {
      $blocks = array_values(array_filter(
          $refused->content,
          fn ($block) => $block->type !== 'tool_use',
      ));
      $last = end($blocks);
      if ($last instanceof \Anthropic\Beta\Messages\BetaTextBlock) {
          $trimmed = $last->withText(rtrim($last->text));
          $blocks[count($blocks) - 1] = $trimmed;
      }

      return BetaAssistantMessageParam::fromArray(['content' => $blocks]);
  };

  $response = $client->beta->messages->create(...$request);
  $details = $response->stopDetails;
  if ($details instanceof \Anthropic\Beta\Messages\BetaRefusalStopDetails) {
      $plain = [...$request, 'model' => Model::CLAUDE_OPUS_4_8];
      $attempts = [];
      if ($details->fallbackCreditToken !== null) {
          $withToken = [
              ...$plain,
              'fallbackCreditToken' => $details->fallbackCreditToken,
          ];
          if ($details->fallbackHasPrefillClaim !== false) {
              $messages = [
                  ...$request['messages'],
                  $continuation($response),
              ];
              $attempts[] = [...$withToken, 'messages' => $messages];
          }
          $attempts[] = $withToken;
      }
      // A retry with no token would run server tools again
      $types = array_map(fn ($block) => $block->type, $response->content);
      $serverTypes = ['server_tool_use', 'mcp_tool_use'];
      if (array_intersect($types, $serverTypes) === []) {
          $attempts[] = $plain;
      }

      foreach ($attempts as $index => $attempt) {
          try {
              $response = $client->beta->messages->create(...$attempt);
              break;
          } catch (\Anthropic\Core\Exceptions\BadRequestException $error) {
              if ($index === array_key_last($attempts)) {
                  throw $error;
              }
          }
      }
  }
  echo $response->model, PHP_EOL;
  ```

  ```ruby Ruby
  require "anthropic"

  client = Anthropic::Client.new
  request = {
    model: Anthropic::Model::CLAUDE_OPUS_5_5,
    max_tokens: 1024,
    cache_control: {type: :ephemeral},
    messages: [
      {role: "user", content: "How do I prevent buffer overflows in C?"}
    ],
    betas: [Anthropic::AnthropicBeta::FALLBACK_CREDIT_2026_07_01]
  }

  # Build the assistant turn to continue: drop tool_use blocks, trim trailing whitespace
  def continuation(content)
    blocks = content.map(&:to_h).reject do |block|
      block[:type] == :tool_use
    end
    last = blocks.last
    if last && last[:type] == :text
      blocks[-1] = last.merge(text: last[:text].rstrip)
    end
    {role: "assistant", content: blocks}
  end

  response = client.beta.messages.create(**request)
  details = response.stop_details
  if details.is_a?(Anthropic::Beta::BetaRefusalStopDetails)
    plain = request.merge(model: Anthropic::Model::CLAUDE_OPUS_4_8)
    attempts = []
    if (token = details.fallback_credit_token)
      with_token = plain.merge(fallback_credit_token: token)
      if details.fallback_has_prefill_claim != false
        messages = [*request[:messages], continuation(response.content)]
        attempts << with_token.merge(messages: messages)
      end
      attempts << with_token
    end
    # A retry with no token would run server tools again
    types = response.content.map(&:type)
    unless types.intersect?([:server_tool_use, :mcp_tool_use])
      attempts << plain
    end

    attempts.each_with_index do |attempt, index|
      response = client.beta.messages.create(**attempt)
      break
    rescue Anthropic::Errors::BadRequestError
      raise if index == attempts.length - 1
    end
  end
  puts response.model
  ```

  ```rust Rust
  // Build the assistant turn to continue: drop tool_use blocks, trim trailing whitespace
  fn continuation(refused: &BetaMessage) -> BetaMessage {
      let mut turn = refused.clone();
      turn.content
          .retain(|block| !matches!(block, BetaContentBlock::ToolUse(_)));
      if let Some(BetaContentBlock::Text(block)) = turn.content.last_mut() {
          block.text.truncate(block.text.trim_end().len());
      }
      turn
  }

  #[tokio::main]
  async fn main() -> anthropic::Result<()> {
      let client = Client::from_env()?;
      let messages = client.beta().messages();
      let question = BetaMessageParam::user("How do I prevent buffer overflows in C?");
      let request = MessageCreateParams::builder()
          .model(Model::ClaudeOpus5_5)
          .max_tokens(1024)
          .messages([question])
          .cache_control(BetaCacheControlEphemeral::new())
          .add_beta(AnthropicBeta::FallbackCredit2026_07_01)
          .build();

      let mut response = messages.create(&request).await?;
      if let Some(BetaStopDetails::Refusal(details)) = &response.stop_details {
          let plain = request.model(Model::ClaudeOpus4_8);
          let mut attempts = Vec::new();
          if let Some(token) = &details.fallback_credit_token {
              let with_token = plain.clone().fallback_credit_token(token);
              if details.fallback_has_prefill_claim != Some(false) {
                  attempts.push(with_token.clone().add_message(continuation(&response)));
              }
              attempts.push(with_token);
          }
          // A retry with no token would run server tools again
          let ran_tools = response.content.iter().any(|block| {
              matches!(
                  block,
                  BetaContentBlock::ServerToolUse(_) | BetaContentBlock::McpToolUse(_)
              )
          });
          if !ran_tools {
              attempts.push(plain);
          }

          let count = attempts.len();
          for (index, attempt) in attempts.into_iter().enumerate() {
              match messages.create(attempt).await {
                  Err(CallError::Api(error)) if error.status() == 400 && index + 1 < count => {}
                  result => {
                      response = result?;
                      break;
                  }
              }
          }
      }
      println!("{}", response.model);
      Ok(())
  }
  ```
</CodeGroup>

## What you’ll notice

* **A missing flag still continues:** The code continues the response unless `fallback_has_prefill_claim` is `false`, because some [cloud platforms](https://platform.claude.com/docs/en/build-with-claude/fallback-credit/redemption#cloud-platforms) can leave it out.
* **Only a 400 error steps down:** A 529 error that says redemption is temporarily unavailable doesn’t use up the token, and the SDK retries the same request.
* **The last retry gives up the credit:** It sends no token, so it goes through at the normal price.
* **Server tools stop the steps:** When server tools have run, the code skips the retry with no token. The 400 error reaches your code, which can show the cost or ask the user before it runs the tools again.
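
One way to handle that last case is to catch the error and ask before sending the retry with no token. This is a minimal sketch. `RetryRejected`, `answer_with_consent`, and the three callbacks are hypothetical stand-ins for the SDK’s 400 error, your retry code, and your UI.

```python
from collections.abc import Callable


# Hypothetical stand-in for the 400 error from the last token retry
class RetryRejected(Exception):
    pass


def answer_with_consent(
    retry_with_token: Callable[[], str],
    retry_without_token: Callable[[], str],
    confirm: Callable[[str], bool],
) -> str:
    try:
        return retry_with_token()
    except RetryRejected:
        # Dropping the token costs the normal price and reruns server tools
        if not confirm("Retry at the normal price and run server tools again?"):
            raise
        return retry_without_token()


# Hypothetical callback that simulates a rejected token
def rejected() -> str:
    raise RetryRejected("token rejected")


answer = answer_with_consent(rejected, lambda: "fresh answer", lambda prompt: True)
print(answer)
# fresh answer
```

If the user declines, the original error is re-raised and the tools don’t run a second time.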

## More on fallback credit

<CardGroup cols={2}>
  <Card title="Fallback credit" icon="scales" href="https://platform.claude.com/docs/en/build-with-claude/fallback-credit">
    Retry a refused request on another model without paying to cache the conversation twice.
  </Card>

  <Card title="Fallback credit pricing" icon="coins" href="https://platform.claude.com/docs/en/build-with-claude/fallback-credit/pricing">
    What the credit takes off a retry’s bill, and where the response shows it.
  </Card>

  <Card title="Fallback credit troubleshooting" icon="tool" href="https://platform.claude.com/docs/en/build-with-claude/fallback-credit/troubleshooting">
    Fixes for a missing token, a credit that didn’t apply, and each error that a retry can return.
  </Card>
</CardGroup>

## Reference

<CardGroup cols={2}>
  <Card title="Fallback credit redemption" icon="file" href="https://platform.claude.com/docs/en/build-with-claude/fallback-credit/redemption">
    When a refusal has a credit token, what a retry must match, and how each mode and platform handles it.
  </Card>
</CardGroup>