---
title: Refusals and fallback examples
url: https://platform.claude.com/docs/en/build-with-claude/refusals-and-fallback/examples
description: See refusal handling and fallback in use. Each example includes a sample and its result.
---

<CardGroup cols={2}>
  <Card title="Retrying a refused request on another model" icon="arrows-clockwise" href="https://platform.claude.com/docs/en/build-with-claude/refusals-and-fallback/examples/retrying-a-refused-request-on-another-model">
    Detect a refusal in your own code, resend the request to a second model, and continue the conversation on that model.
  </Card>

  <Card title="Streaming a response with server-side fallback" icon="lightning" href="https://platform.claude.com/docs/en/build-with-claude/refusals-and-fallback/examples/streaming-a-response-with-server-side-fallback">
    Show text as it streams, mark the point where another model takes over, and identify which model answered.
  </Card>

  <Card title="Recovering from a rejected fallback credit retry" icon="scales" href="https://platform.claude.com/docs/en/build-with-claude/refusals-and-fallback/examples/recovering-from-a-rejected-fallback-credit-retry">
    Step down through simpler retries when the API rejects a credit token, without running server tools twice.
  </Card>

  <Card title="Retrying refused batch requests" icon="stack" href="https://platform.claude.com/docs/en/build-with-claude/refusals-and-fallback/examples/retrying-refused-batch-requests">
    Find the refused requests in a batch’s results and send them to another model in a second batch.
  </Card>

  <Card title="Classifier fallback and billing for Claude Fable 5" icon="book" href="https://platform.claude.com/cookbook/fable-5-fallback-billing-guide">
    Detect a refused request and fall back to another model, on the server or in the SDK.
  </Card>
</CardGroup>
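
As a preview of the pattern in the first card, here is a minimal sketch of detecting a refusal in your own code, retrying on a second model, and staying on that model afterward. It assumes a refusal is signaled by a `stop_reason` of `"refusal"`. The `send` callable, the `FallbackConversation` class, the `fake_send` stub, and the model names are hypothetical and exist only for illustration. The code on the linked pages may differ.

```python
from typing import Callable

# Assumption: `send(model, messages)` is a hypothetical wrapper around your API
# client that returns a dict with "stop_reason" and "content" keys.
SendFn = Callable[[str, list], dict]


def is_refusal(response: dict) -> bool:
    # Assumption: a refused request is marked with stop_reason == "refusal".
    return response.get("stop_reason") == "refusal"


class FallbackConversation:
    """Hypothetical helper that switches models after the first refusal."""

    def __init__(self, send: SendFn, primary: str, fallback: str) -> None:
        self.send = send
        self.model = primary  # The model that receives the next request.
        self.fallback = fallback
        self.messages: list = []

    def ask(self, text: str) -> dict:
        pending = self.messages + [{"role": "user", "content": text}]
        response = self.send(self.model, pending)

        if is_refusal(response) and self.model != self.fallback:
            # Switch permanently so later turns also go to the fallback model.
            self.model = self.fallback
            response = self.send(self.model, pending)

        if not is_refusal(response):
            # Record the turn only when a model answered it.
            reply = {"role": "assistant", "content": response["content"]}
            self.messages = pending + [reply]
        return response


calls = []  # Records which model each request was sent to.


def fake_send(model: str, messages: list) -> dict:
    """Hypothetical stub: the primary model refuses, any other model answers."""
    calls.append(model)
    if model == "primary-model":
        return {"stop_reason": "refusal", "content": ""}
    return {"stop_reason": "end_turn", "content": f"reply from {model}"}


chat = FallbackConversation(fake_send, "primary-model", "fallback-model")
first = chat.ask("First question")
second = chat.ask("Follow-up question")
print(calls)  # ['primary-model', 'fallback-model', 'fallback-model']
```

In this sketch, the refused response never enters the history, so the second model receives the same messages as the first. If the second model also refuses, `ask` returns that refusal instead of retrying again.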