---
title: Client-side fallback reference
url: https://platform.claude.com/docs/en/build-with-claude/refusals-and-fallback/client-side-fallback/reference
description: The middleware's names and options in each SDK, its retry rules, and how it differs by language.
featureMetadata:
  status: beta
  supportedModels:
    - claude-fable-5-2
    - claude-mythos-5-2
    - claude-fable-5-1
    - claude-mythos-5-1
    - claude-fable-5
    - claude-mythos-5
    - claude-opus-5-6
    - claude-opus-5-5
    - claude-opus-5
    - claude-sonnet-5-6
    - claude-sonnet-5-5
    - claude-haiku-5-5
  supportedPlatforms:
    Claude API: beta
    Amazon Bedrock: beta
    Amazon Bedrock (bedrock-runtime): beta
    Claude Platform on AWS: beta
    Claude Models on Google Cloud (Anthropic managed): beta
    Claude Models on Google Cloud (Google managed): beta
    Microsoft Foundry: beta
---

## Names

| SDK | Middleware | State | Pass the state with |
| ----- | ----- | ----- | ----- |
| Python | `BetaRefusalFallbackMiddleware` | `BetaFallbackState()` | `with state:` |
| TypeScript | `betaRefusalFallbackMiddleware()` | `new BetaFallbackState()` | The `fallbackState` request option |
| C# | `BetaRefusalFallbackHandler` | `BetaFallbackState.Create()` | `using (state.Use())` |
| Go | `betafallback.BetaRefusalFallbackMiddleware()` | `&betafallback.BetaFallbackState{}` | `betafallback.WithBetaFallbackState(state)` |
| Java | `BetaRefusalFallbackInterceptor` | `BetaFallbackState.create()` | `RequestOptions.builder().fallbackState(state)` |
| PHP | `RefusalFallbackMiddleware` | `new BetaFallbackState()` | The `fallbackState` request option or the constructor’s `state` |
| Ruby | `Anthropic::BetaRefusalFallbackMiddleware` | `Anthropic::BetaFallbackState.new` | `request_options: {fallback_state: state}` |

The Rust SDK and the `ant` CLI don’t have the middleware.

## Options

| Option | SDKs | Default | Description |
| ----- | ----- | ----- | ----- |
| Fallback list | All | None | Entries in the shape of a [`fallbacks` entry](https://platform.claude.com/docs/en/api/beta/messages/create#create.fallbacks), tried in order. An empty list turns the middleware off |
| `betas` | Python, TypeScript, C#, Java, Ruby | `fallback-credit-2026-07-01` | Betas added to every request that the middleware handles. An empty list sends none, and refusals then have no credit token |
| `onError` | TypeScript | Logs the error | Called when a streamed refusal reaches your code, with `kind` set to `no_credit_token`, `chain_exhausted`, or `request_failed` |
| `onFallback` | PHP | None | Called before each retry, with the refused message, the entry, and its index |

The Go and PHP SDKs always send `fallback-credit-2026-07-01`.
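
The `betas` rules can be modeled in a few lines of plain Python. This is a minimal sketch, not SDK code: the function `middleware_betas` and the lowercase SDK names are hypothetical, and it assumes that a list you pass replaces the default instead of adding to it.

```python
from typing import List, Optional

DEFAULT_BETA = "fallback-credit-2026-07-01"


def middleware_betas(sdk: str, betas: Optional[List[str]] = None) -> List[str]:
    """Hypothetical helper: the betas that the middleware adds to a request."""
    if sdk in {"go", "php"}:
        # These SDKs have no option and always send the credit beta.
        return [DEFAULT_BETA]
    if betas is None:
        # The option was left unset, so the default applies.
        return [DEFAULT_BETA]
    # Assumption: an explicit list, even an empty one, replaces the default.
    return list(betas)


print(middleware_betas("python"))      # ['fallback-credit-2026-07-01']
print(middleware_betas("python", []))  # []
```

Leaving the option unset and passing an empty list are different cases: only the empty list leaves refusals without a credit token.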

## Requests that it handles

* The middleware handles Create a Message calls made through the beta namespace, with or without streaming. Other calls pass through untouched. The PHP clients for Amazon Bedrock (`bedrock-mantle`) and Microsoft Foundry have no beta namespace, so write the retry yourself for those clients.
* It retries only on `stop_reason: "refusal"`, whatever the refusal’s category. An error on the first request comes back as usual.
* A request that sets `fallbacks` raises an SDK error before anything is sent.
* A retry passes only through middleware that’s registered after the fallback middleware. Register the fallback middleware on the client so that it gets each request before a cloud platform’s client rewrites the request.
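
The first three rules can be sketched as two checks, one before the request and one after the response. The names `handles`, `should_retry`, `is_beta_create`, and `FallbackConfigError` are hypothetical, and requests and responses are plain dictionaries.

```python
class FallbackConfigError(Exception):
    """Hypothetical stand-in for the SDK error."""


def handles(request: dict, is_beta_create: bool) -> bool:
    """Return True if the middleware takes the call, False to pass it through."""
    if not is_beta_create:
        return False
    if "fallbacks" in request:
        raise FallbackConfigError("the request sets fallbacks")
    return True


def should_retry(message: dict) -> bool:
    """Only a refusal triggers a retry. The category is not consulted."""
    return message.get("stop_reason") == "refusal"


print(should_retry({"stop_reason": "refusal"}))   # True
print(should_retry({"stop_reason": "end_turn"}))  # False
```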

## Entries

Each retry starts from your original request and applies one entry. Entries never build on each other.

| In the entry | In the retry |
| ----- | ----- |
| A field with a value | Replaces the request’s value |
| A field set to `null` | Removes the field |
| A field left out | Keeps the request’s value |
| `output_config` | Follows the same three rules, for each subfield |
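
The merge rules in the table can be sketched as follows. The function `apply_entry`, the model names, and the field values are hypothetical. The sketch assumes that `output_config` merges one level deep and that setting it to `null` removes the whole object.

```python
import copy


def apply_entry(request: dict, entry: dict) -> dict:
    """Hypothetical helper: build one retry from the original request."""
    retry = copy.deepcopy(request)  # Never modify the original request.
    for key, value in entry.items():
        if value is None:
            # null removes the field (assumed to hold for output_config too).
            retry.pop(key, None)
        elif key == "output_config":
            # Assumption: subfields merge one level deep.
            merged = dict(retry.get("output_config") or {})
            for sub_key, sub_value in value.items():
                if sub_value is None:
                    merged.pop(sub_key, None)
                else:
                    merged[sub_key] = copy.deepcopy(sub_value)
            retry["output_config"] = merged
        else:
            retry[key] = copy.deepcopy(value)
    return retry  # Fields that the entry leaves out keep the request's value.


request = {
    "model": "primary-model",
    "max_tokens": 1024,
    "speed": "fast",
    "output_config": {"effort": "high"},
}
entry = {"model": "fallback-model", "speed": None, "output_config": {"effort": "low"}}
print(apply_entry(request, entry))
# {'model': 'fallback-model', 'max_tokens': 1024, 'output_config': {'effort': 'low'}}
```

Because each call copies the original request, a field that one entry removes is back in place for the next entry.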

* The list has no length limit and can name any model. A model outside the [permitted fallback models](https://platform.claude.com/docs/en/build-with-claude/refusals-and-fallback/reference/fallback-models#permitted-fallback-models) answers at the normal price, with no credit.
* The middleware doesn’t adjust settings for the fallback model, so an unsupported effort level or `speed` returns that model’s 400 error. Set values that the fallback model supports on the entry.
* `thinking: {"type": "between_tools"}` is the exception. The retry sends it as `disabled`, unless the entry’s own `thinking` [applies](https://platform.claude.com/docs/en/build-with-claude/refusals-and-fallback/client-side-fallback/reference#streaming).
* A request that leaves out `thinking` gets the fallback model’s default, which is no thinking on Claude Opus 4.8. To keep thinking, send `{"type": "adaptive"}` on the request.
* The credit token is sent with `mode: "best_effort"`, so a token that fails doesn’t fail the retry.
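
The two `thinking` rules can be sketched together. The function `retry_thinking` and its `entry_thinking_applies` flag are hypothetical, and the sketch assumes that `disabled` is sent as `{"type": "disabled"}`. A return value of `None` means that the retry leaves out the field, so the fallback model’s default applies.

```python
from typing import Optional


def retry_thinking(
    request: dict, entry: dict, entry_thinking_applies: bool
) -> Optional[dict]:
    """Hypothetical helper: the thinking value that a retry sends."""
    if entry_thinking_applies and "thinking" in entry:
        return entry["thinking"]  # The entry wins, and None removes the field.
    thinking = request.get("thinking")
    if thinking is not None and thinking.get("type") == "between_tools":
        # Assumption: "disabled" is sent in this shape.
        return {"type": "disabled"}
    return thinking


request = {"thinking": {"type": "between_tools"}}
entry = {"model": "fallback-model", "thinking": {"type": "adaptive"}}
print(retry_thinking(request, entry, True))   # {'type': 'adaptive'}
print(retry_thinking(request, entry, False))  # {'type': 'disabled'}
```

The flag is false for a streamed retry in the SDKs that apply only `model` and `speed`.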

## Non-streaming

The middleware retries every refusal, with or without a credit token. The message that you get starts with one `fallback` block for each handover, and its `usage` comes from the last request. If the list runs out, you get the last refusal unchanged.
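
The retry loop might look like this minimal sketch. The names `create_with_fallback`, `send`, and `fake_send` and the model names are hypothetical. The sketch uses a shallow merge in place of the full entry rules, reduces the `fallback` block to its `type`, leaves out the credit token, and lets errors propagate.

```python
from typing import Callable, List


def create_with_fallback(
    send: Callable[[dict], dict], request: dict, entries: List[dict]
) -> dict:
    """Hypothetical model of the non-streaming retry loop."""
    message = send(request)
    handovers = []
    for entry in entries:
        if message["stop_reason"] != "refusal":
            break
        # Simplified merge: each retry starts from the original request.
        message = send({**request, **entry})
        handovers.append({"type": "fallback"})  # Assumed, reduced block shape.
    if message["stop_reason"] == "refusal":
        return message  # The list ran out: the last refusal, unchanged.
    # Every other field, including usage, comes from the last response.
    return {**message, "content": handovers + message["content"]}


def fake_send(request: dict) -> dict:
    """Stand-in for the API: only model-c answers."""
    if request["model"] == "model-c":
        return {"stop_reason": "end_turn", "content": [{"type": "text", "text": "ok"}]}
    return {"stop_reason": "refusal", "content": []}


result = create_with_fallback(
    fake_send, {"model": "model-a"}, [{"model": "model-b"}, {"model": "model-c"}]
)
print([block["type"] for block in result["content"]])
# ['fallback', 'fallback', 'text']
```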

| When a retry returns an error | SDKs |
| ----- | ----- |
| The error is raised | Python, TypeScript, Java |
| The error is raised. After a 400 error, a retry that had a token is first sent once more without it | Go, PHP |
| The next entry runs, and the last entry’s error is raised. After a 400 error, a retry with a token and entry fields other than `model` is first sent once more without the token | C# |
| The next entry runs, and you get the refusal if the last entry fails | Ruby |
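
The error table holds two separate decisions: whether to resend without the token first, and what to do when the retry still fails. This sketch separates them. The function names, the action strings, and the lowercase SDK names are hypothetical.

```python
def resends_without_token(sdk: str, status: int, had_token: bool, entry: dict) -> bool:
    """Hypothetical helper: is the failed retry sent once more with no token?"""
    if status != 400 or not had_token:
        return False
    if sdk in {"go", "php"}:
        return True
    if sdk == "csharp":
        # C# resends only when the entry changes more than the model.
        return any(key != "model" for key in entry)
    return False


def after_failed_retry(sdk: str, is_last_entry: bool) -> str:
    """Hypothetical helper: the action once a retry has finally failed."""
    if sdk in {"csharp", "ruby"} and not is_last_entry:
        return "next_entry"
    if sdk == "ruby":
        return "return_refusal"  # Ruby, last entry.
    return "raise_error"


print(resends_without_token("csharp", 400, True, {"model": "m"}))  # False
print(after_failed_retry("ruby", is_last_entry=True))              # return_refusal
```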

The PHP SDK adds a `fallback` block only for a retry that carried a token, and it then also fills `usage.iterations`.

## Streaming

The middleware adds the fallback model’s events to the open stream, so you get one `message_start`, a `fallback` block at each handover, and `usage.iterations` in the final `message_delta`. When the refusal allows it, the fallback model continues the partial output. If the API rejects the continuation, the middleware sends the retry once more without it.

| Case | Python, Go, PHP | TypeScript, C#, Java, Ruby |
| ----- | ----- | ----- |
| Refusal with a credit token | Retried | Retried |
| Refusal with no token, before any output | Retried | Returned to you |
| Refusal with no token, partway through | Returned to you | Returned to you |
| Entry fields that apply | All | `model` and `speed` only |

[When a refusal has a token](https://platform.claude.com/docs/en/build-with-claude/fallback-credit/redemption#when-a-refusal-has-a-token) lists the conditions for getting a token. If a fallback request fails, the middleware skips that entry and moves the token to the next one. If every entry fails, you get the refusal.
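
The streaming table can be read as two small functions. This is a sketch of the rules, not SDK code: `retries_stream`, `stream_entry`, and the lowercase SDK names are hypothetical.

```python
FULL_SUPPORT = {"python", "go", "php"}  # Hypothetical labels for the first column.


def retries_stream(sdk: str, has_token: bool, output_started: bool) -> bool:
    """Hypothetical helper: is a streamed refusal retried?"""
    if has_token:
        return True  # Every SDK retries a refusal that has a credit token.
    # With no token, only these SDKs retry, and only before any output.
    return sdk in FULL_SUPPORT and not output_started


def stream_entry(sdk: str, entry: dict) -> dict:
    """Hypothetical helper: the entry fields that a streamed retry applies."""
    if sdk in FULL_SUPPORT:
        return dict(entry)
    return {key: value for key, value in entry.items() if key in {"model", "speed"}}


entry = {"model": "fallback-model", "thinking": {"type": "adaptive"}}
print(retries_stream("java", has_token=False, output_started=False))  # False
print(stream_entry("typescript", entry))  # {'model': 'fallback-model'}
```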

## History

The middleware removes `fallback` blocks from the history before it sends a request, so you can store responses unchanged. A client without the middleware sends those blocks as they are, and the API then requires a `server-side-fallback` beta.

| SDKs | Other blocks removed from a turn that has a `fallback` block |
| ----- | ----- |
| C#, Go, Java | Before the last `fallback` block: thinking blocks, `connector_text`, every `tool_use`, and each `server_tool_use` with no result |
| Python, TypeScript, Ruby | None. After a fallback partway through a stream, [leave out those blocks](https://platform.claude.com/docs/en/build-with-claude/refusals-and-fallback/server-side-fallback/responses#send-the-turn-back) yourself |
| PHP | Unanswered `tool_use` blocks, on streaming requests. Leave out the other blocks yourself |

Thinking blocks in other turns pass through unchanged, and the API drops the ones that the fallback model can’t read. [Which model switches keep the reasoning](https://platform.claude.com/docs/en/build-with-claude/preserved-thinking#which-model-switches-keep-reasoning) lists the cases.
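
The C#, Go, and Java row can be sketched as a filter over one turn’s blocks. The function `clean_turn` is hypothetical. The sketch assumes that thinking blocks have the type `thinking` or `redacted_thinking`, and that a result block points to its call through a `tool_use_id` that matches the call’s `id`.

```python
from typing import List

# Assumption: these two thinking types cover "thinking blocks".
ALWAYS_DROP = {"thinking", "redacted_thinking", "connector_text", "tool_use"}


def clean_turn(blocks: List[dict]) -> List[dict]:
    """Hypothetical helper: filter one turn before sending it back."""
    positions = [i for i, block in enumerate(blocks) if block["type"] == "fallback"]
    if not positions:
        return list(blocks)  # A turn with no fallback block is unchanged.
    last = positions[-1]
    # Assumption: a result block names its call in tool_use_id.
    answered = {block["tool_use_id"] for block in blocks if "tool_use_id" in block}
    kept = []
    for i, block in enumerate(blocks):
        kind = block["type"]
        if kind == "fallback":
            continue
        unanswered = kind == "server_tool_use" and block["id"] not in answered
        if i < last and (kind in ALWAYS_DROP or unanswered):
            continue
        kept.append(block)
    return kept


turn = [
    {"type": "thinking"},
    {"type": "text", "text": "partial"},
    {"type": "server_tool_use", "id": "a"},
    {"type": "fallback"},
    {"type": "thinking"},
    {"type": "text", "text": "rest"},
]
print([block["type"] for block in clean_turn(turn)])  # ['text', 'thinking', 'text']
```

Blocks after the last `fallback` block are kept, including their thinking.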

## Message threads

The middleware changes `model` and keeps `thread`. A [message thread](https://platform.claude.com/docs/en/build-with-claude/message-threads) keeps one model, so retrying a request that continues a thread fails with `thread_fingerprint_mismatch`. Send requests without `thread`. The [tool runner](https://platform.claude.com/docs/en/agents-and-tools/tool-use/tool-runner) uses a thread by default, so [turn off the thread](https://platform.claude.com/docs/en/build-with-claude/message-threads#sdk-helper-more).
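
One way to catch this before a refusal does is a guard in your own code. The function `require_no_thread` is hypothetical, and the request is a plain dictionary.

```python
def require_no_thread(request: dict) -> dict:
    """Hypothetical guard for requests that go through the fallback middleware."""
    if "thread" in request:
        raise ValueError("a fallback retry changes model, so leave out thread")
    return request


checked = require_no_thread({"model": "primary-model", "messages": []})
```

The guard raises an error instead of deleting the key.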

## State

* The state holds the position of the entry that took over. Requests that share it start at that entry.
* Use one state for each conversation or for any wider scope that should move together.
* With no state, every request starts at the model that you requested. Every SDK except Go logs one warning.
* The state lives in memory. To keep it across processes, store its index and set that index on a new state. The index is `index` in Python, TypeScript, PHP, and Ruby, `Index` in C#, `Index()` and `SetIndex()` in Go, and `index()` in Java.
* The index is a position, so a state used with a shorter list raises an error.
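
These rules can be modeled with a small stand-in class. `SketchState`, `starting_model`, and the model names are hypothetical, and the sketch assumes a zero-based index with `None` for a state in which no entry has taken over. The SDKs might represent that case differently.

```python
import json
from dataclasses import dataclass
from typing import List, Optional


@dataclass
class SketchState:
    """Hypothetical stand-in for the SDK's state object."""

    index: Optional[int] = None  # Assumption: None means no handover yet.


def starting_model(
    request: dict, entries: List[dict], state: Optional[SketchState]
) -> str:
    """Return the model that the next request starts at."""
    if state is None or state.index is None:
        return request["model"]
    if not 0 <= state.index < len(entries):
        raise IndexError("the state points outside the fallback list")
    return entries[state.index].get("model", request["model"])


entries = [{"model": "model-b"}, {"model": "model-c"}]
saved = json.dumps({"index": SketchState(index=1).index})  # Store only the index.
restored = SketchState(index=json.loads(saved)["index"])   # Rebuild it elsewhere.
print(starting_model({"model": "model-a"}, entries, restored))  # model-c
```

Because only a position is stored, reordering the list would point a saved index at a different entry.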

## More on client-side fallback

<CardGroup cols={2}>
  <Card title="Client-side fallback" icon="code" href="https://platform.claude.com/docs/en/build-with-claude/refusals-and-fallback/client-side-fallback">
    Have the SDK retry a refused request on the models that you list.
  </Card>

  <Card title="Client-side fallback troubleshooting" icon="tool" href="https://platform.claude.com/docs/en/build-with-claude/refusals-and-fallback/client-side-fallback/troubleshooting">
    Fixes for refusals that the middleware didn’t retry and for errors on the retry.
  </Card>
</CardGroup>