---
title: Fallback with fast mode
url: https://platform.claude.com/docs/en/build-with-claude/refusals-and-fallback/reference/fast-mode
description: Which speed a fallback attempt runs at, and what to set for each way of falling back.
featureMetadata:
  supportedModels:
    - claude-fable-5-2
    - claude-mythos-5-2
    - claude-fable-5-1
    - claude-mythos-5-1
    - claude-fable-5
    - claude-mythos-5
    - claude-opus-5-6
    - claude-opus-5-5
    - claude-opus-5
    - claude-sonnet-5-6
    - claude-sonnet-5-5
    - claude-haiku-5-5
  supportedPlatforms:
    Claude API: stable
    Amazon Bedrock: stable
    Amazon Bedrock (bedrock-runtime): stable
    Claude Platform on AWS: stable
    Claude Models on Google Cloud (Anthropic managed): stable
    Claude Models on Google Cloud (Google managed): stable
    Microsoft Foundry: stable
---

## Server-side fallback

A fallback attempt runs and is billed at fast speed if the request sets `speed: "fast"` and you have [fast mode](https://platform.claude.com/docs/en/build-with-claude/fast-mode#feature-availability) on the fallback model. Otherwise, or when that model’s fast mode rate limit is reached, it runs at standard speed. A `speed` on the model’s entry in `fallbacks` overrides this.

| `speed` on the entry | The attempt runs at |
| ----- | ----- |
| Not set | Fast if the request sets `speed: "fast"` and fast mode is available and has room. Otherwise, standard |
| `null` | Standard, with the `server-side-fallback-2026-07-01` beta. With `server-side-fallback-2026-06-01`, it counts as not set |
| `"standard"` | Standard |
| `"fast"` | Fast only. On a model with no fast mode, the whole request returns a 400 error. If your fast mode limit on that model is 0 or reached, you get the previous refusal |

* With `fallbacks: "default"`, no entry can set `speed`. To control speed, name the fallback models yourself.
* An attempt that’s turned away at fast speed and then runs at standard speed counts as two requests against that model’s requests-per-minute limit.
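
The rules in the table can be sketched as one decision function. This is a minimal sketch, not the server’s code: `attempt_outcome`, its parameters, its return strings, and the model name are hypothetical, and `fast_has_room` is assumed to mean that your fast mode limit on the model is above 0 and not yet reached.

```python
# Hypothetical helper: a sketch of the table, not part of any SDK.
def attempt_outcome(entry, request_speed, model_has_fast, fast_has_room, beta):
    speed = entry.get("speed")

    if speed is None:
        # An explicit null means standard only with the 2026-07-01 beta
        if "speed" in entry and beta == "server-side-fallback-2026-07-01":
            return "standard"
        # Not set: follow the request where fast mode is available and has room
        if request_speed == "fast" and model_has_fast and fast_has_room:
            return "fast"
        return "standard"

    if speed == "standard":
        return "standard"

    # "fast" on the entry never drops to standard speed
    if not model_has_fast:
        return "400 error"
    return "fast" if fast_has_room else "previous refusal"


entry = {"model": "fallback-model", "speed": None}  # Hypothetical model name
print(attempt_outcome(entry, "fast", True, True, "server-side-fallback-2026-07-01"))  # standard
print(attempt_outcome(entry, "fast", True, True, "server-side-fallback-2026-06-01"))  # fast
```

The same `null` entry gives a different speed under each beta, while `"standard"` gives standard speed under both.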

To send `null`, use the form for your SDK:

| SDK | Entry with a `null` speed |
| ----- | ----- |
| Python | `{"model": model, "speed": None}` |
| TypeScript | `{ model, speed: null }` |
| C# | `new BetaFallbackParam(model) { Speed = null }` |
| Go | `ExtraFields: map[string]any{"speed": nil}` |
| Java | `.speed(Optional.empty())` |
| PHP | `BetaFallbackParam::with(model: $model)->withSpeed(null)` |
| Ruby | `{model: model, speed: nil}` |
| Rust | `Nullable::Null` |
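
These forms matter because a `null` value and a missing key are different JSON. This minimal sketch uses the standard `json` module instead of an SDK to show the difference. `drop_none` is a hypothetical stand-in for any code of yours that strips empty values before sending.

```python
import json


# Hypothetical cleanup step that removes keys whose value is None
def drop_none(entry):
    return {key: value for key, value in entry.items() if value is not None}


null_speed = {"model": "claude-opus-4-8", "speed": None}

# The key is kept, so the entry sends null
print(json.dumps(null_speed))  # {"model": "claude-opus-4-8", "speed": null}

# The key is gone, so the entry counts as not set
print(json.dumps(drop_none(null_speed)))  # {"model": "claude-opus-4-8"}
```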

## Client-side fallback

Set `speed` to `null`, not `"standard"`, on each entry. A `null` value removes `speed` from the retry. An entry that leaves `speed` out retries a fast mode request at `"fast"`, which returns a 400 error on a model with no fast mode. If that retry gets a 429 or 529 error instead, the middleware sends it once more without `speed`. An entry with `"fast"` stays fast only.

With the following client, a refused fast mode request goes to Claude Opus 4.8 at standard speed.

<CodeGroup exclude="shell">
  ```python Python
  from anthropic import Anthropic, BetaRefusalFallbackMiddleware

  client = Anthropic(
      middleware=[
          # None removes speed from the retry
          BetaRefusalFallbackMiddleware([{"model": "claude-opus-4-8", "speed": None}]),
      ],
  )

  response = client.beta.messages.create(
      model="claude-opus-5-5",
      max_tokens=1024,
      speed="fast",
      messages=[{"role": "user", "content": "How do I prevent buffer overflows in C?"}],
  )
  print("Served by", response.model)
  ```

  ```typescript TypeScript
  import { betaRefusalFallbackMiddleware } from "@anthropic-ai/sdk";

  const client = new Anthropic({
    // null removes speed from the retry
    middleware: [betaRefusalFallbackMiddleware([{ model: "claude-opus-4-8", speed: null }])]
  });

  const response = await client.beta.messages.create({
    model: "claude-opus-5-5",
    max_tokens: 1024,
    speed: "fast",
    messages: [{ role: "user", content: "How do I prevent buffer overflows in C?" }]
  });
  console.log("Served by", response.model);
  ```

  ```csharp C#
  using Anthropic.Helpers;
  // ...

  AnthropicClient client = new()
  {
      Handlers =
      [
          new BetaRefusalFallbackHandler
          {
              // A null Speed removes speed from the retry
              Fallbacks = [new(Model.ClaudeOpus4_8) { Speed = null }],
          },
      ],
  };

  MessageCreateParams parameters = new()
  {
      Model = Model.ClaudeOpus5_5,
      MaxTokens = 1024,
      Speed = Speed.Fast,
      Messages =
      [
          new BetaUserMessageParam
          {
              Content = "How do I prevent buffer overflows in C?",
          },
      ],
  };

  var response = await client.Beta.Messages.Create(parameters);
  Console.WriteLine($"Served by {response.Model.Raw()}");
  ```

  ```go Go
  import (
  	// ...
  	"github.com/anthropics/anthropic-sdk-go/v2/lib/betafallback"
  	// ...
  )
  // ...
  	client := anthropic.NewClient(
  		option.WithMiddleware(betafallback.BetaRefusalFallbackMiddleware(
  			[]anthropic.BetaFallbackParam{{
  				Model: anthropic.ModelClaudeOpus4_8,
  				// The Speed field can't hold nil, so set it here to remove
  				// speed from the retry
  				ExtraFields: map[string]any{"speed": nil},
  			}},
  		)),
  	)

  	params := anthropic.BetaMessageNewParams{
  		Model:     anthropic.ModelClaudeOpus5_5,
  		MaxTokens: 1024,
  		Speed:     anthropic.BetaMessageNewParamsSpeedFast,
  		Messages: []anthropic.BetaMessageParam{
  			anthropic.NewBetaUserMessage(
  				anthropic.NewBetaTextBlock(
  					"How do I prevent buffer overflows in C?",
  				),
  			),
  		},
  	}

  	response, err := client.Beta.Messages.New(context.Background(), params)
  	if err != nil {
  		log.Fatal(err)
  	}
  	fmt.Println("Served by", response.Model)
  ```

  ```java Java
  import com.anthropic.helpers.BetaRefusalFallbackInterceptor;
  import com.anthropic.models.beta.messages.BetaFallbackParam;
  // ...

  void main() {
      AnthropicClient client = AnthropicOkHttpClient.builder()
          .fromEnv()
          .addInterceptor(BetaRefusalFallbackInterceptor.builder()
              .addFallback(BetaFallbackParam.builder()
                  .model(Model.CLAUDE_OPUS_4_8)
                  // An empty speed removes it from the retry
                  .speed(Optional.empty())
                  .build())
              .build())
          .build();

      MessageCreateParams params = MessageCreateParams.builder()
          .model(Model.CLAUDE_OPUS_5_5)
          .maxTokens(1024)
          .speed(MessageCreateParams.Speed.FAST)
          .addUserMessage("How do I prevent buffer overflows in C?")
          .build();

      BetaMessage response = client.beta().messages().create(params);
      IO.println("Served by " + response.model().asString());
  }
  ```

  ```php PHP
  use Anthropic\Lib\Middleware\RefusalFallbackMiddleware;
  // ...

  // Use an array: BetaFallbackParam::with(speed: null) drops the null
  $fallback = ['model' => Model::CLAUDE_OPUS_4_8, 'speed' => null];
  $client = new Client(
      requestOptions: [
          'middleware' => [new RefusalFallbackMiddleware([$fallback])],
      ],
  );

  $response = $client->beta->messages->create(
      model: Model::CLAUDE_OPUS_5_5,
      maxTokens: 1024,
      speed: 'fast',
      messages: [
          [
              'role' => 'user',
              'content' => 'How do I prevent buffer overflows in C?',
          ],
      ],
  );
  echo "Served by {$response->model}\n";
  ```

  ```ruby Ruby
  require "anthropic"

  # nil removes speed from the retry
  fallback = {model: Anthropic::Model::CLAUDE_OPUS_4_8, speed: nil}
  client = Anthropic::Client.new(
    middleware: [Anthropic::BetaRefusalFallbackMiddleware.new([fallback])]
  )

  response = client.beta.messages.create(
    model: Anthropic::Model::CLAUDE_OPUS_5_5,
    max_tokens: 1024,
    speed: :fast,
    messages: [
      {role: "user", content: "How do I prevent buffer overflows in C?"}
    ]
  )
  puts "Served by #{response.model}"
  ```

  ```rust Rust
  use anthropic::{
      ClientBuilder, Nullable,
      beta::BetaRefusalFallbackMiddleware,
      types::{
          beta::messages::{BetaFallbackParam, BetaMessageParam, BetaSpeed, MessageCreateParams},
          messages::Model,
      },
  };

  #[tokio::main]
  async fn main() -> anthropic::Result<()> {
      // Null removes speed from the retry
      let fallbacks = [BetaFallbackParam::new(Model::ClaudeOpus4_8).speed(Nullable::Null)];
      let client = ClientBuilder::from_env()
          .middleware(BetaRefusalFallbackMiddleware::new(fallbacks))
          .build()?;

      let question = BetaMessageParam::user("How do I prevent buffer overflows in C?");
      let params = MessageCreateParams::builder()
          .model(Model::ClaudeOpus5_5)
          .max_tokens(1024)
          .messages([question])
          .speed(BetaSpeed::Fast)
          .build();
      let response = client.beta().messages().create(params).await?;
      println!("Served by {}", response.model);
      Ok(())
  }
  ```
</CodeGroup>
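
The way an entry’s `speed` shapes the retry can be sketched without an SDK. This is a minimal model of the rules at the start of this section, not the middleware’s source: `retry_on_entry` and `send` are hypothetical, and `send` is assumed to return only an HTTP status code.

```python
# Hypothetical sketch of one fallback entry's retry, not the SDK middleware.
def retry_on_entry(request, entry, send):
    # The entry's fields replace the request's fields
    retry = {**request, **entry}
    if "speed" in entry and entry["speed"] is None:
        del retry["speed"]  # null removes speed from the retry

    status = send(retry)

    # Only a speed carried over from the request gets one more try without it
    inherited = "speed" not in entry and "speed" in retry
    if inherited and status in (429, 529):
        retry = {key: value for key, value in retry.items() if key != "speed"}
        status = send(retry)
    return status


sent = []


# Hypothetical transport: rate limits fast requests and records each speed sent
def send(params):
    sent.append(params.get("speed"))
    return 429 if params.get("speed") == "fast" else 200


request = {"model": "claude-opus-5-5", "speed": "fast"}
print(retry_on_entry(request, {"model": "fallback-model-with-fast-mode"}, send))  # 200
print(sent)  # ['fast', None]
```

In this sketch, an entry with `"speed": None` gets the same result in one request instead of two.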

## Your own retry

Delete `speed` to retry at standard speed. Keep it only if you have fast mode on the fallback model, and send any beta that fast mode needs there. Deleting `speed` keeps a credit token valid, but adding `speed` invalidates it, as described in [Fields that must match](https://platform.claude.com/docs/en/build-with-claude/fallback-credit/redemption#fields-that-must-match).
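
One way to apply this is to copy the request and only ever remove `speed`. This is a minimal sketch: `build_retry`, `fast_models`, and the fallback model names are hypothetical, `fast_models` is assumed to be a set you maintain of models where you have fast mode, and betas and other fields are left out.

```python
# Hypothetical helper that builds the parameters for your own retry
def build_retry(request, fallback_model, fast_models):
    # Copy the request so the original stays unchanged
    retry = {**request, "model": fallback_model}
    if fallback_model not in fast_models:
        retry.pop("speed", None)  # Retry at standard speed
    return retry  # speed is kept or removed, never added


request = {"model": "claude-opus-5-5", "max_tokens": 1024, "speed": "fast"}
fast_models = {"model-with-fast"}  # Assumption: your own list

print(build_retry(request, "model-without-fast", fast_models))
# {'model': 'model-without-fast', 'max_tokens': 1024}
print(build_retry(request, "model-with-fast", fast_models))
# {'model': 'model-with-fast', 'max_tokens': 1024, 'speed': 'fast'}
```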

## Cloud platforms

These rules apply to client-side fallback and to your own retry.

| Platform | What to do |
| ----- | ----- |
| Claude Models on Google Cloud (Google managed) | Don’t send the `fast-mode-2026-02-01` beta. A standard-speed request with it returns a 400 error, and the middleware’s retry would send it again. Fast mode doesn’t need it there |
| Microsoft Foundry | Fast mode has [its own model IDs](https://platform.claude.com/docs/en/build-with-claude/fast-mode#fast-mode-on-microsoft-foundry). For each fallback, name a deployment of a different model, without `-fast` |
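
Both rules can be checked before you send anything. This is a minimal sketch: the function, beta, and deployment names other than `fast-mode-2026-02-01` are hypothetical, and it assumes that each Microsoft Foundry deployment is named after its model ID and that fast mode IDs end in `-fast`.

```python
FAST_MODE_BETA = "fast-mode-2026-02-01"


# Hypothetical helper for Google Cloud (Google managed): leave out the fast mode beta
def betas_for_google_managed(betas):
    return [beta for beta in betas if beta != FAST_MODE_BETA]


# Hypothetical helper for Microsoft Foundry: list the fallbacks that break the rule.
# Assumption: deployment names match model IDs, and fast mode IDs end in "-fast".
def invalid_foundry_fallbacks(requested, fallbacks):
    base_model = requested.removesuffix("-fast")
    return [
        name
        for name in fallbacks
        if name.endswith("-fast") or name == base_model
    ]


print(betas_for_google_managed([FAST_MODE_BETA, "other-beta"]))  # ['other-beta']
print(invalid_foundry_fallbacks("model-a-fast", ["model-a", "model-b-fast", "model-b"]))
# ['model-a', 'model-b-fast']
```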

## Which speed ran

Read `usage.speed` on the response. In a stream, `usage.speed` keeps the value from the first event, and no field shows the speed of a fallback model that takes over later in the stream.
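
If you log speed, one option is to record it as unknown in that case instead of trusting the first value. This is a minimal sketch: `speed_to_log` is hypothetical, `usage` is assumed to be a plain dictionary, and `took_over_mid_stream` is a flag you would work out yourself, not an API field.

```python
# Hypothetical helper that picks the speed to record for the final answer
def speed_to_log(usage, took_over_mid_stream):
    if took_over_mid_stream:
        # usage["speed"] still holds the first event's value
        return "unknown"
    return usage.get("speed", "unknown")


print(speed_to_log({"speed": "fast"}, took_over_mid_stream=False))  # fast
print(speed_to_log({"speed": "fast"}, took_over_mid_stream=True))  # unknown
```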

## More on refusals and fallback

<CardGroup cols={2}>
  <Card title="Refusals and fallback" icon="shield" href="https://platform.claude.com/docs/en/build-with-claude/refusals-and-fallback">
    What a declined request looks like, and how to get an answer from another model.
  </Card>

  <Card title="Refusals and fallback pricing" icon="coins" href="https://platform.claude.com/docs/en/build-with-claude/refusals-and-fallback/pricing">
    Which refusals are billed, and what a retry on another model adds.
  </Card>

  <Card title="Refusals and fallback troubleshooting" icon="tool" href="https://platform.claude.com/docs/en/build-with-claude/refusals-and-fallback/troubleshooting">
    Fixes for empty responses, repeated refusals, and refusals that no fallback retried.
  </Card>
</CardGroup>

## More reference

<CardGroup cols={2}>
  <Card title="Refusal responses" icon="file" href="https://platform.claude.com/docs/en/build-with-claude/refusals-and-fallback/reference/responses">
    The fields of a refusal, when it arrives, and how it shows in batches, threads, compaction, and Managed Agents.
  </Card>

  <Card title="Refusal categories" icon="file" href="https://platform.claude.com/docs/en/build-with-claude/refusals-and-fallback/reference/categories">
    What each value of the refusal category covers, which models return it, and how to handle it.
  </Card>

  <Card title="Fallback models" icon="file" href="https://platform.claude.com/docs/en/build-with-claude/refusals-and-fallback/reference/fallback-models">
    Which models can take over a refused request, and what to change in the request when they do.
  </Card>
</CardGroup>

## Examples

<CardGroup cols={2}>
  <Card title="Retrying a refused request on another model" icon="arrows-clockwise" href="https://platform.claude.com/docs/en/build-with-claude/refusals-and-fallback/examples/retrying-a-refused-request-on-another-model">
    Detect a refusal in your own code, send the request to a second model, and keep the conversation there.
  </Card>
</CardGroup>