---
title: Refusals and fallback reference
url: https://platform.claude.com/docs/en/build-with-claude/refusals-and-fallback/reference
description: Look up the fields, rules, and limits of refusals, fallback, and fallback credit.
---

To learn what refusals and fallback are and how to handle them, see [Refusals and fallback](https://platform.claude.com/docs/en/build-with-claude/refusals-and-fallback).

<CardGroup cols={2}>
  <Card title="Refusal responses" icon="file" href="https://platform.claude.com/docs/en/build-with-claude/refusals-and-fallback/reference/responses">
    The fields of a refusal, when it arrives, and how it appears in batches, threads, compaction, and Managed Agents.
  </Card>

  <Card title="Refusal categories" icon="file" href="https://platform.claude.com/docs/en/build-with-claude/refusals-and-fallback/reference/categories">
    What each refusal category value covers, which models return it, and how to handle it.
  </Card>

  <Card title="Fallback models" icon="file" href="https://platform.claude.com/docs/en/build-with-claude/refusals-and-fallback/reference/fallback-models">
    Which models can take over a refused request, and what to change in the request when they do.
  </Card>

  <Card title="Fallback with fast mode" icon="file" href="https://platform.claude.com/docs/en/build-with-claude/refusals-and-fallback/reference/fast-mode">
    Which speed a fallback attempt runs at, and what to set for each fallback method.
  </Card>

  <Card title="Server-side fallback requests" icon="file" href="https://platform.claude.com/docs/en/build-with-claude/refusals-and-fallback/server-side-fallback/requests">
    The rules for the `fallbacks` field, how each attempt’s settings resolve, and how the field interacts with other features.
  </Card>

  <Card title="Server-side fallback responses" icon="file" href="https://platform.claude.com/docs/en/build-with-claude/refusals-and-fallback/server-side-fallback/responses">
    What a response contains after a fallback, with and without streaming, and what to send back on the next turn.
  </Card>

  <Card title="Client-side fallback reference" icon="file" href="https://platform.claude.com/docs/en/build-with-claude/refusals-and-fallback/client-side-fallback/reference">
    The middleware’s names and options in each SDK, its retry rules, and how it differs across languages.
  </Card>

  <Card title="Fallback credit redemption" icon="file" href="https://platform.claude.com/docs/en/build-with-claude/fallback-credit/redemption">
    When a refusal includes a credit token, what a retry must match, and how each mode and platform handles redemption.
  </Card>
</CardGroup>