---
title: Server-side fallback requests
url: https://platform.claude.com/docs/en/build-with-claude/refusals-and-fallback/server-side-fallback/requests
description: The rules for the fallbacks field, how each attempt's settings resolve, and how it works with other features.
featureMetadata:
  status: beta
  betaHeader: server-side-fallback-2026-07-01
  supportedModels:
    - claude-fable-5-2
    - claude-mythos-5-2
    - claude-fable-5-1
    - claude-mythos-5-1
    - claude-fable-5
    - claude-opus-5-6
    - claude-opus-5-5
    - claude-opus-5
    - claude-sonnet-5-6
    - claude-sonnet-5-5
  supportedPlatforms:
    Claude API: beta
    Claude Models on Google Cloud (Anthropic managed): beta
---

## The `fallbacks` field

`fallbacks` takes either `"default"` or a list of entries. For the full schema, see `create.fallbacks` on `beta/messages/create` in [the API reference](https://platform.claude.com/docs/en/api/beta/messages/create#create.fallbacks).

Only a refusal from a safety classifier triggers a fallback. The beta header alone changes nothing: a request without `fallbacks` doesn’t fall back.
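
The following minimal sketch shows the three request shapes side by side. It builds the bodies and doesn’t send them. The prompt and token limit are for illustration. If you change the models, check that your fallback model is permitted for your requested model. Authentication and version headers are left out.

```python
import json

# The beta is enabled through the anthropic-beta header.
headers = {
    "anthropic-beta": "server-side-fallback-2026-07-01",
    "content-type": "application/json",
}

# The prompt and token limit are illustrative only.
base = {
    "model": "claude-opus-5-5",
    "max_tokens": 1024,
    "messages": [{"role": "user", "content": "Summarize this report."}],
}

# No fallbacks field: a refusal is returned as is, even with the header set.
no_fallback = dict(base)

# Default routing: the refusal's category selects the fallback model.
default_routing = {**base, "fallbacks": "default"}

# Explicit list. Each entry must be a permitted fallback for base["model"].
listed = {**base, "fallbacks": [{"model": "claude-opus-5"}]}

print(json.dumps(listed, indent=2))
```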

## Default routing

With `fallbacks: "default"`, the refusal’s category selects the fallback model. Anthropic sets the routing for each model and can change it.

* The routing is one level deep. If the selected model declines too, its refusal is the response.
* If a category has no recommended model or [is excluded from server-side fallback](https://platform.claude.com/docs/en/build-with-claude/refusals-and-fallback/reference/categories#handling-by-category), the refusal stands.
* A model that you can’t access is dropped with no error. If that leaves no model for the category, the refusal stands.
* If the requested model has no fallback models, the request runs on that model alone.
* Default routing has no entries to configure. To control a fallback model’s settings, name the model in a list instead.
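
The rules above can be sketched as a small decision function. This is a rough model of the behavior, not the API’s implementation. The `Result` type, the routing table, and the model and category names are placeholders.

```python
from dataclasses import dataclass
from typing import Callable, Optional


@dataclass
class Result:
    """Hypothetical outcome of one attempt."""
    model: str
    refusal_category: Optional[str] = None  # None means the model answered


def run_with_default_routing(
    model: str,
    call: Callable[[str], Result],
    routing: dict,
    excluded: set,
    accessible: set,
) -> Result:
    result = call(model)
    category = result.refusal_category

    # An answer, or a refusal in an excluded category, is final.
    if category is None or category in excluded:
        return result

    # Models you can't access are dropped with no error.
    recommended = routing.get(model, {}).get(category)
    if recommended is None or recommended not in accessible:
        return result  # the refusal stands

    # One level deep: this result is final, even if it is another refusal.
    return call(recommended)


# Hypothetical routing table, model names, and category name.
ROUTING = {"model-a": {"category-x": "model-b"}}


def fake_call(model: str) -> Result:
    # Stand-in for a model call: only model-a refuses.
    return Result(model, "category-x" if model == "model-a" else None)


answer = run_with_default_routing("model-a", fake_call, ROUTING, set(), {"model-b"})
print(answer.model)  # model-b
```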

## Lists

| Limit | Value | Beyond the limit |
| ----- | ----- | ----- |
| Entries | 1–3 | 400 error |
| Attempts for each entry | 1 | The next entry runs |

* Entries run in order. Each must differ from the requested model and from the other entries, after aliases resolve.
* Each entry must name one of the requested model’s [permitted fallback models](https://platform.claude.com/docs/en/build-with-claude/refusals-and-fallback/reference/fallback-models#permitted-fallback-models).
* An entry takes `model`, `max_tokens`, `thinking`, `output_config`, and `speed`. Any other key returns a 400 error.
* The API validates the request against every named model before the first one runs. After the settings resolve, the request must be valid as a direct request to each model. The API can also accept a schema that it can’t enforce on a fallback model. In that case, no attempt runs on that model or on later entries, and you receive the refusal. See [Structured outputs and strict tool use](https://platform.claude.com/docs/en/build-with-claude/refusals-and-fallback/server-side-fallback/responses#structured-outputs-and-strict-tool-use).
* If the requested model or a fallback model refuses with an [excluded category](https://platform.claude.com/docs/en/build-with-claude/refusals-and-fallback/reference/categories#handling-by-category), the API returns that refusal and tries no more models.
* `fallbacks` covers one request. It doesn’t carry over to model calls that your tools make.
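
A minimal sketch of the list rules, split into an up-front check and an ordered run. The function names, the alias table, and the model and category names are hypothetical. It leaves out the per-model validation of the request, the schema case, and the case where every model declines.

```python
ALLOWED_KEYS = {"model", "max_tokens", "thinking", "output_config", "speed"}


def validate_fallbacks(requested, entries, permitted, aliases):
    """Raise ValueError where the API would return a 400 error."""
    if not 1 <= len(entries) <= 3:
        raise ValueError("fallbacks takes 1 to 3 entries")

    # Compare models only after aliases resolve.
    seen = {aliases.get(requested, requested)}
    for entry in entries:
        extra = set(entry) - ALLOWED_KEYS
        if extra:
            raise ValueError(f"unknown keys: {sorted(extra)}")
        model = aliases.get(entry["model"], entry["model"])
        if model in seen:
            raise ValueError(f"duplicate model: {model}")
        if model not in permitted:
            raise ValueError(f"not a permitted fallback model: {model}")
        seen.add(model)


def run_list(requested, entries, call, excluded):
    """Try each model once, in order. call returns a refusal category or None."""
    for model in [requested] + [entry["model"] for entry in entries]:
        category = call(model)
        # Stop on an answer or on a refusal in an excluded category.
        if category is None or category in excluded:
            return model, category
    # The case where every model declines is left out.


# Hypothetical models: model-a and model-b refuse, model-c answers.
entries = [{"model": "model-b"}, {"model": "model-c", "max_tokens": 2048}]
refusals = {"model-a": "category-x", "model-b": "category-x"}

validate_fallbacks("model-a", entries, {"model-b", "model-c"}, aliases={})
print(run_list("model-a", entries, refusals.get, excluded=set()))  # ('model-c', None)
```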

## Settings for each attempt

Each attempt starts from the original request, plus its own entry. Attempts never inherit from each other. `messages`, `system`, `tools`, `tool_choice`, and the other fields carry over unchanged.

With the `server-side-fallback-2026-07-01` beta, `output_config.effort`, `output_config.task_budget`, `thinking`, and `speed` resolve in this order:

1. The entry’s own value.
2. The request’s value, if the fallback model supports it.
3. The fallback model’s default, with no error.

The [`fallbacks` field](https://platform.claude.com/docs/en/build-with-claude/refusals-and-fallback/server-side-fallback/requests#the-fallbacks-field) reference gives the support test for each setting.
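
The three steps can be sketched as a lookup for one setting, including the case where an entry sets the value to `null`. The flat setting names, the `supports` check, and the default values are assumptions for illustration, not real model defaults.

```python
def resolve_setting(name, entry, request, supports, defaults):
    """Resolve one setting for one attempt (hypothetical helper)."""
    if name in entry:
        # Step 1: the entry's own value. None (JSON null) skips step 2.
        value = entry[name]
        return defaults[name] if value is None else value

    # Step 2: the request's value, if the fallback model supports it.
    value = request.get(name)
    if value is not None and supports(name, value):
        return value

    # Step 3: the fallback model's default, with no error.
    return defaults[name]


# Assumption: nested settings are flattened, and these defaults are made up.
request = {"output_config.effort": "high", "speed": "fast"}
defaults = {"output_config.effort": "medium", "speed": "standard"}


def supports(name, value):
    # Hypothetical fallback model with no fast mode.
    return (name, value) != ("speed", "fast")


effort = "output_config.effort"
print(resolve_setting(effort, {}, request, supports, defaults))              # high
print(resolve_setting(effort, {effort: None}, request, supports, defaults))  # medium
print(resolve_setting("speed", {}, request, supports, defaults))             # standard
```

The function reads only the original request and one entry, so one attempt can’t inherit from another.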

* `null` on an entry skips step 2, so the attempt gets the model’s default.
* Each attempt’s `max_tokens` limits only its own output, so a stream’s total can be higher.
* A client library that sends unset fields as `null` clears these settings on every entry. The SDK leaves unset fields out.
* An entry’s `thinking` can’t have the type `between_tools`.
* When a Claude Sonnet 5.5 request with `between_tools` falls back to Claude Sonnet 5, the attempt runs with `thinking: {"type": "disabled"}` and returns no thinking text.
* An invalid value on a supported field, such as an entry’s `speed: "fast"` on a model with no fast mode, still returns a 400 error.
* The response doesn’t report what an attempt resolved to, apart from `usage.speed`. [Fallback with fast mode](https://platform.claude.com/docs/en/build-with-claude/refusals-and-fallback/reference/fast-mode) covers speed.
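
If you build request bodies without the SDK, a sentinel value is one way to keep “unset” apart from an explicit `null`. The sketch also adds up the `max_tokens` of each attempt to get an upper bound on a stream’s total output. Both helpers, the model names, and the token limits are hypothetical.

```python
import json

UNSET = object()  # marks a field that should be left out of the JSON


def make_entry(model, *, max_tokens=UNSET, thinking=UNSET,
               output_config=UNSET, speed=UNSET):
    """Hypothetical helper: drop unset fields, keep an explicit None."""
    fields = {
        "max_tokens": max_tokens,
        "thinking": thinking,
        "output_config": output_config,
        "speed": speed,
    }
    return {"model": model, **{k: v for k, v in fields.items() if v is not UNSET}}


def max_stream_output(request_max_tokens, entries):
    """Hypothetical helper: upper bound on output across all attempts."""
    total = request_max_tokens  # the attempt on the requested model
    for entry in entries:
        limit = entry.get("max_tokens")
        # A missing or null max_tokens counts as not set, so the request's applies.
        total += request_max_tokens if limit is None else limit
    return total


print(json.dumps(make_entry("model-b")))              # {"model": "model-b"}
print(json.dumps(make_entry("model-b", speed=None)))  # {"model": "model-b", "speed": null}

entries = [make_entry("model-b"), make_entry("model-c", max_tokens=2048)]
print(max_stream_output(1024, entries))  # 4096
```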

## Betas

| Case | `server-side-fallback-2026-07-01` | `server-side-fallback-2026-06-01` |
| ----- | ----- | ----- |
| `"default"` | Accepted | 400 error |
| List | Accepted | Accepted |
| Unsupported `thinking`, effort, or task budget from the request | Uses the model’s default | 400 error. Set the whole field on the entry |
| Unsupported `speed: "fast"` from the request | Standard speed | Standard speed |
| `output_config` on an entry | Combines field by field | Replaces the whole object |
| `null` on an entry | Unsets the value. For `max_tokens`, counts as not set | Counts as not set |

With any other `server-side-fallback` beta, `fallbacks` returns a 400 error. Both betas in the table are also [fallback credit betas](https://platform.claude.com/docs/en/build-with-claude/fallback-credit/redemption#betas), so a refusal includes the fallback credit token fields.
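
The `output_config` and `null` rows are the easiest to trip over, so here is a minimal sketch of how the two betas differ. The helper and the sample values are assumptions, and the check for whether the fallback model supports each value is left out.

```python
JULY = "server-side-fallback-2026-07-01"
JUNE = "server-side-fallback-2026-06-01"


def merge_output_config(request_config, entry, beta):
    """Hypothetical helper: the output_config that one attempt starts from."""
    if "output_config" not in entry:
        return dict(request_config)

    value = entry["output_config"]
    if value is None:
        # July: null unsets the value. June: null counts as not set.
        return {} if beta == JULY else dict(request_config)

    # July: combine field by field. June: replace the whole object.
    merged = {**request_config, **value} if beta == JULY else dict(value)
    # A null field ends up absent under either beta.
    return {k: v for k, v in merged.items() if v is not None}


# Assumption: illustrative effort levels and a placeholder format.
request_config = {
    "effort": "high",
    "format": {"type": "json_schema", "schema": {"type": "object"}},
}
entry = {"model": "model-b", "output_config": {"effort": "low"}}

print(sorted(merge_output_config(request_config, entry, JULY)))  # ['effort', 'format']
print(sorted(merge_output_config(request_config, entry, JUNE)))  # ['effort']
```

In this sketch, the same entry keeps the request’s `format` under the July beta and loses it under the June beta.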

## Other features

| Feature | With `fallbacks` |
| ----- | ----- |
| [Batch processing](https://platform.claude.com/docs/en/build-with-claude/batch-processing) | Not accepted |
| [Fallback credit](https://platform.claude.com/docs/en/build-with-claude/fallback-credit) token | Not accepted in the same request. A refusal can still return a token |
| [Client-side fallback](https://platform.claude.com/docs/en/build-with-claude/refusals-and-fallback/client-side-fallback) | The SDK raises an error. Use a client with no middleware |
| [Prompt caching](https://platform.claude.com/docs/en/build-with-claude/prompt-caching) | Caches belong to one model, so the fallback model doesn’t read the first model’s cache |
| [Server tools](https://platform.claude.com/docs/en/agents-and-tools/tool-use/server-tools), [MCP connector](https://platform.claude.com/docs/en/agents-and-tools/mcp-connector), [advisor tool](https://platform.claude.com/docs/en/agents-and-tools/tool-use/advisor-tool) | Carried over. The fallback model can call them |
| [Forced tool use](https://platform.claude.com/docs/en/agents-and-tools/tool-use/define-tools#forcing-tool-use) | Each listed model must accept it |
| [Async tools](https://platform.claude.com/docs/en/agents-and-tools/tool-use/async-tools-with-other-features#fallback-models) | Each listed model must support them. Default routing skips models that don’t |
| [Mid-conversation changes](https://platform.claude.com/docs/en/build-with-claude/mid-conversation-system-messages#feature-availability) | Each listed model must support `system` messages. Claude Sonnet 5 doesn’t |
| [Per-message effort](https://platform.claude.com/docs/en/build-with-claude/effort-per-message) | Claude Opus 4.8 ignores it, with no error. It’s a `system` message, so the rule for mid-conversation changes applies |
| [Structured outputs](https://platform.claude.com/docs/en/build-with-claude/structured-outputs) | The format carries over. With `server-side-fallback-2026-07-01`, a `null` `output_config` or `format` on an entry clears it. With `server-side-fallback-2026-06-01`, an entry’s `output_config` with no `format` clears it. After a refusal partway through a stream, unfinished JSON can come before the `fallback` block, so read the last `text` block. A request with a schema might get no fallback. See [Structured outputs and strict tool use](https://platform.claude.com/docs/en/build-with-claude/refusals-and-fallback/server-side-fallback/responses#structured-outputs-and-strict-tool-use) |
| [Tool runner](https://platform.claude.com/docs/en/agents-and-tools/tool-use/tool-runner) | Works without streaming. A stream can fail after a fallback |
| [Message threads](https://platform.claude.com/docs/en/build-with-claude/message-threads#fallbacks) | Send `fallbacks` on every request of a thread or on none. A turn that a fallback model wrote isn’t stored. The API might skip a fallback model |
| [Compaction](https://platform.claude.com/docs/en/build-with-claude/compaction), [context editing](https://platform.claude.com/docs/en/build-with-claude/context-editing) | Carried over. A declined summary doesn’t fall back |
| [Preserved thinking](https://platform.claude.com/docs/en/build-with-claude/preserved-thinking) | The fallback model answers without the [thinking blocks](https://platform.claude.com/docs/en/build-with-claude/refusals-and-fallback/reference/fallback-models#thinking-blocks) that it can’t read |
| Images with `"oversized_image": "error"` | Checked up front against every listed model, and the error’s target size fits all of them. Default routing drops a model that would [resize the image](https://platform.claude.com/docs/en/build-with-claude/vision-coordinates#oversized-image-error) |
| [Token counting](https://platform.claude.com/docs/en/build-with-claude/token-counting) | Not accepted. Count with each model’s ID |
| [Service tiers](https://platform.claude.com/docs/en/api/service-tiers) | Each attempt uses the request’s `service_tier` |
| [Images from MCP tools](https://platform.claude.com/docs/en/agents-and-tools/mcp-connector#handle-images-that-the-api-leaves-out) | Left out after a fallback model takes over, with no error |
| [Resumable Messages](https://platform.claude.com/docs/en/build-with-claude/resumption-refusals#server-side-fallback) | The fallback model starts the interrupted text again. No fallback runs on a request that resumes after `max_tokens` or the server timeout |
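
Two rows in the table call for client code: reading structured output after a fallback, and counting tokens with each model’s ID. The following is a minimal sketch of both. The helper names, the simplified block shapes, and the fields copied into each count request are assumptions.

```python
import json


def parse_structured_output(content):
    """Hypothetical helper: parse the last text block of a response."""
    texts = [block["text"] for block in content if block["type"] == "text"]
    if not texts:
        raise ValueError("response has no text block")
    # Earlier text blocks can hold unfinished JSON from a refused attempt.
    return json.loads(texts[-1])


def count_token_bodies(request):
    """Hypothetical helper: one count request per model, without fallbacks."""
    fallbacks = request.get("fallbacks")
    # With "default", the request names no fallback models.
    entries = fallbacks if isinstance(fallbacks, list) else []
    models = [request["model"]] + [entry["model"] for entry in entries]
    # Assumption: only these input fields are copied.
    shared = {k: request[k] for k in ("messages", "system", "tools") if k in request}
    return [{"model": model, **shared} for model in models]


# Assumption: block shapes are simplified, and the fallback block's fields are omitted.
content = [
    {"type": "text", "text": '{"title": "Quar'},
    {"type": "fallback"},
    {"type": "text", "text": '{"title": "Quarterly report"}'},
]
print(parse_structured_output(content))  # {'title': 'Quarterly report'}

request = {
    "model": "model-a",
    "messages": [{"role": "user", "content": "Hello"}],
    "fallbacks": [{"model": "model-b"}],
}
print([body["model"] for body in count_token_bodies(request)])  # ['model-a', 'model-b']
```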

## More on server-side fallback

<CardGroup cols={2}>
  <Card title="Server-side fallback" icon="arrows-clockwise" href="https://platform.claude.com/docs/en/build-with-claude/refusals-and-fallback/server-side-fallback">
    Have the API retry a refused request on another model and return one response.
  </Card>

  <Card title="Server-side fallback pricing" icon="coins" href="https://platform.claude.com/docs/en/build-with-claude/refusals-and-fallback/server-side-fallback/pricing">
    How each attempt of a request is billed, and where the response reports it.
  </Card>

  <Card title="Server-side fallback troubleshooting" icon="tool" href="https://platform.claude.com/docs/en/build-with-claude/refusals-and-fallback/server-side-fallback/troubleshooting">
    Fixes for requests that didn’t fall back, responses from an unexpected model, and errors on the fallbacks field.
  </Card>
</CardGroup>

## More reference

<CardGroup cols={2}>
  <Card title="Server-side fallback responses" icon="file" href="https://platform.claude.com/docs/en/build-with-claude/refusals-and-fallback/server-side-fallback/responses">
    What a response holds after a fallback, with and without streaming, and what to send back on the next turn.
  </Card>
</CardGroup>

## Examples

<CardGroup cols={2}>
  <Card title="Streaming a response with server-side fallback" icon="lightning" href="https://platform.claude.com/docs/en/build-with-claude/refusals-and-fallback/examples/streaming-a-response-with-server-side-fallback">
    Show text as it streams, mark the point where another model takes over, and find the model that answered.
  </Card>
</CardGroup>